# Individual Contributor License Agreement ("Agreement") v2.2

Thank you for your interest in the Claude for Legal project (the "Project"), owned and managed by Anthropic, PBC (the "Company"). To clarify the intellectual property license granted with Contributions from any person or entity, the Company must have on file a signed Contributor License Agreement ("CLA") from each Contributor, indicating agreement with the license terms below. This Agreement is for Your protection as a Contributor as well as the protection of the Company and its users. It does not change Your rights to use Your own Contributions for any other purpose.

You accept and agree to the following terms and conditions for Your Contributions (present and future) that You submit to the Company. In return, the Company shall not use Your Contributions in a way that is contrary to the public benefit or inconsistent with its bylaws in effect at the time of the Contribution. Except for the license granted herein to the Company and recipients of software distributed by the Company, You reserve all right, title, and interest in and to Your Contributions.

## 1. Definitions

"You" (or "Your") shall mean the copyright owner or legal entity authorized by the copyright owner that is making this Agreement with the Company. For legal entities, the entity making a Contribution and all other entities that control, are controlled by, or are under common control with that entity are considered to be a single Contributor. For the purposes of this definition, "control" means (i) the power, direct or indirect, to cause the direction or management of such entity, whether by contract or otherwise, or (ii) ownership of fifty percent (50%) or more of the outstanding shares, or (iii) beneficial ownership of such entity.

"Contribution" shall mean any original work of authorship, including any modifications or additions to an existing work, that is intentionally submitted by You to the Company for inclusion in, or documentation of, any of the products owned or managed by the Company (the "Work"). For the purposes of this definition, "submitted" means any form of electronic, verbal, or written communication sent to the Company or its representatives, including but not limited to communication on electronic mailing lists, source code control systems, and issue tracking systems that are managed by, or on behalf of, the Company for the purpose of discussing and improving the Work, but excluding communication that is conspicuously marked or otherwise designated in writing by You as "Not a Contribution."

## 2. Grant of Copyright License

Subject to the terms and conditions of this Agreement, You hereby grant to the Company and to recipients of software distributed by the Company a perpetual, worldwide, non-exclusive, no-charge, royalty-free, irrevocable copyright license to reproduce, prepare derivative works of, publicly display, publicly perform, sublicense, and distribute Your Contributions and such derivative works.

## 3. Grant of Patent License

Subject to the terms and conditions of this Agreement, You hereby grant to the Company and to recipients of software distributed by the Company a perpetual, worldwide, non-exclusive, no-charge, royalty-free, irrevocable (except as stated in this section) patent license to make, have made, use, offer to sell, sell, import, and otherwise transfer the Work, where such license applies only to those patent claims licensable by You that are necessarily infringed by Your Contribution(s) alone or by combination of Your Contribution(s) with the Work to which such Contribution(s) was submitted. If any entity institutes patent litigation against You or any other entity (including a cross-claim or counterclaim in a lawsuit) alleging that your Contribution, or the Work to which you have contributed, constitutes direct or contributory patent infringement, then any patent licenses granted to that entity under this Agreement for that Contribution or Work shall terminate as of the date such litigation is filed.

## 4. Legal Entitlement

You represent that You are legally entitled to grant the above license. If Your employer(s) has rights to intellectual property that You create that includes Your Contributions, You represent that You have received permission to make Contributions on behalf of that employer, that Your employer has waived such rights for Your Contributions to the Company, or that Your employer has executed a separate Corporate CLA with the Company.

## 5. Original Creation

You represent that each of Your Contributions is Your original creation (see section 7 for submissions on behalf of others). You represent that Your Contribution submissions include complete details of any third-party license or other restriction (including, but not limited to, related patents and trademarks) of which you are personally aware and which are associated with any part of Your Contributions.

## 6. Support and Warranties

You are not expected to provide support for Your Contributions, except to the extent You desire to provide support. You may provide support for free, for a fee, or not at all. Unless required by applicable law or agreed to in writing, You provide Your Contributions on an "AS IS" BASIS, WITHOUT WARRANTIES OR CONDITIONS OF ANY KIND, either express or implied, including, without limitation, any warranties or conditions of TITLE, NON-INFRINGEMENT, MERCHANTABILITY, or FITNESS FOR A PARTICULAR PURPOSE.

## 7. Third-Party Work

Should You wish to submit work that is not Your original creation, You may submit it to the Company separately from any Contribution, identifying the complete details of its source and of any license or other restriction (including, but not limited to, related patents, trademarks, and license agreements) of which You are personally aware, and conspicuously marking the work as "Submitted on behalf of a third-party: [named here]".

## 8. Notification

You agree to notify the Company of any facts or circumstances of which You become aware that would make these representations inaccurate in any respect.
