# CLAUDE.md

Guidance for working on this repo. `claude-for-legal` is a Claude Code plugin
marketplace — twelve first-party legal plugins, one vendor plugin, and five
managed-agent cookbooks. Most work here is editing prompt content (skills,
agents, hooks), plugin metadata, or cookbook config — not application code.

## Layout

```
.claude-plugin/marketplace.json   # the marketplace manifest — one entry per plugin
<plugin>/                         # 12 first-party plugins (commercial-legal, privacy-legal, ...)
  .claude-plugin/plugin.json      # plugin manifest (name, version, description, author)
  .mcp.json                       # MCP servers the plugin connects to
  CLAUDE.md                       # practice-profile TEMPLATE (see "Plugin CLAUDE.md" below)
  README.md                       # per-plugin docs
  skills/<name>/SKILL.md          # one skill per directory
  agents/<name>.md                # subagent definitions
  hooks/hooks.json                # hook config (most plugins ship an empty stub)
  .gitignore
external_plugins/<vendor>/        # vendor-maintained plugins (CoCounsel)
managed-agent-cookbooks/<name>/   # CMA agent.yaml + subagents/ + steering-examples.json
scripts/                          # validate.py, lint-tool-scope.py, orchestrate.py,
                                  # deploy-managed-agent.sh, test-cookbooks.sh
references/                       # shared templates (company-profile, dashboard)
```

## Validation — run before opening a PR

This repo follows the same conventions `anthropics/claude-plugins-official`
enforces in CI. Run the equivalent checks locally:

```bash
# 1. Marketplace + per-plugin schema validation (source of truth)
claude plugin validate .claude-plugin/marketplace.json
for d in */; do [ -f "$d/.claude-plugin/plugin.json" ] && claude plugin validate "$d"; done
claude plugin validate external_plugins/cocounsel-legal

# 2. Cookbook tool-scope lint (orchestrators must not over-grant tools)
python3 scripts/lint-tool-scope.py

# 3. JSON/YAML sanity
python3 -c "import json,glob; [json.load(open(f)) for f in glob.glob('**/*.json', recursive=True)]"
```

### Marketplace invariants (I1–I11)

`claude-plugins-official` layers these invariants on top of the schema check,
and they apply here too. The ones most likely to trip a contributor:

- **I1** — `plugins[]` should be alpha-sorted by name (case-insensitive).
  *Currently a known warning: the array is in a curated display order. If you
  add a plugin, ask before re-sorting the whole array.*
- **I2** — no duplicate plugin names.
- **I3** — `description` 10–2000 chars, no leading/trailing whitespace.
- **I8** — every vendored `source` (`"./<dir>"`) must point at a directory that
  contains `.claude-plugin/plugin.json`.
- **I9** — `source` paths/URLs must contain no shell metacharacters or `..`.
- **I10** — no hidden Unicode (zero-width chars, bidi controls) in
  `name`/`description`.
- **I11** — `name` must match `^[a-z0-9][a-z0-9-]{1,63}$`.
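
The invariants above can be pre-checked locally with something like the sketch
below. It is not the CI implementation: `check_invariants` is a hypothetical
helper, the shell metacharacter set is a guess, "hidden Unicode" is approximated
by Unicode category `Cf`, and only string-valued `source` fields are inspected.

```python
import re
import unicodedata
from pathlib import Path

NAME_RE = re.compile(r"[a-z0-9][a-z0-9-]{1,63}")
# Assumption: this set stands in for "shell metacharacters"; CI may differ.
SHELL_META = set(";&|`$()<>")


def check_invariants(manifest, repo_root):
    """Hypothetical helper: return (invariant, message) pairs for a parsed manifest."""
    problems = []
    plugins = manifest["plugins"]
    names = [p["name"] for p in plugins]

    if names != sorted(names, key=str.lower):
        problems.append(("I1", "plugins[] is not alpha-sorted"))
    for name in sorted({n for n in names if names.count(n) > 1}):
        problems.append(("I2", f"duplicate name: {name}"))

    for plugin in plugins:
        name = plugin["name"]
        desc = plugin.get("description", "")
        source = plugin.get("source")
        if not 10 <= len(desc) <= 2000 or desc != desc.strip():
            problems.append(("I3", f"{name}: bad description length or padding"))
        # Assumption: non-string sources are out of scope for this sketch.
        if isinstance(source, str):
            plugin_json = Path(repo_root) / source / ".claude-plugin" / "plugin.json"
            if source.startswith("./") and not plugin_json.is_file():
                problems.append(("I8", f"{name}: no plugin.json under {source}"))
            if ".." in source or SHELL_META & set(source):
                problems.append(("I9", f"{name}: unsafe source {source!r}"))
        # Assumption: category Cf (format characters) approximates "hidden Unicode";
        # it covers zero-width characters and bidi controls.
        if any(unicodedata.category(c) == "Cf" for c in name + desc):
            problems.append(("I10", f"{name}: hidden Unicode"))
        if not NAME_RE.fullmatch(name):
            problems.append(("I11", f"{name}: name does not match the pattern"))
    return problems
```

Pass it the parsed `.claude-plugin/marketplace.json` and the repo root. Expect
an I1 entry as long as the array stays in its curated order.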

### Frontmatter requirements

Every `agents/*.md` needs `name` and `description`. Every
`skills/<name>/SKILL.md` needs `description`. Every `commands/*.md` needs
`description`. Multi-line descriptions may use `>` block scalars;
`claude plugin validate` parses them correctly.
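
A minimal sketch of a presence check for these keys, assuming frontmatter is
delimited by `---` lines and required keys sit at column 0. Both function names
are hypothetical, and this scans lines instead of parsing YAML, so it is a quick
pre-check and not a substitute for `claude plugin validate`.

```python
import re
from pathlib import Path

REQUIRED = {
    "agents/*.md": {"name", "description"},
    "skills/*/SKILL.md": {"description"},
    "commands/*.md": {"description"},
}


def frontmatter_keys(text):
    """Hypothetical helper: top-level keys in a `---` delimited frontmatter block."""
    lines = text.splitlines()
    if not lines or lines[0].rstrip() != "---":
        return set()
    keys = set()
    for line in lines[1:]:
        if line.rstrip() == "---":
            return keys
        # Block-scalar bodies are indented, so only column-0 keys match here.
        match = re.match(r"([A-Za-z0-9_-]+):", line)
        if match:
            keys.add(match.group(1))
    return set()  # the block was never closed


def missing_frontmatter(plugin_dir):
    """Hypothetical helper: map each offending file to its missing keys."""
    root = Path(plugin_dir)
    missing = {}
    for pattern, required in REQUIRED.items():
        for path in sorted(root.glob(pattern)):
            absent = required - frontmatter_keys(path.read_text(encoding="utf-8"))
            if absent:
                missing[path.relative_to(root).as_posix()] = sorted(absent)
    return missing
```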

## Conventions

### Keep `marketplace.json` in sync with `plugin.json`

For first-party plugins, the `name`, `description`, and `author` in each
`marketplace.json` entry should match the plugin's own
`.claude-plugin/plugin.json` field for field. If you change a plugin's
description in one place, change it in the
other.
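
One way to spot drift is to compare the three fields directly. In this sketch
`find_drift` is a hypothetical helper, and it assumes first-party entries have a
`"./<dir>"` source while vendor entries point under `./external_plugins/`.

```python
import json
from pathlib import Path

SYNCED_FIELDS = ("name", "description", "author")


def find_drift(repo_root):
    """Hypothetical helper: (plugin, field) pairs where the two manifests disagree."""
    root = Path(repo_root)
    market_path = root / ".claude-plugin" / "marketplace.json"
    market = json.loads(market_path.read_text(encoding="utf-8"))
    drift = []
    for entry in market["plugins"]:
        source = entry.get("source")
        # Assumption: first-party means a local "./" source outside external_plugins/.
        if not isinstance(source, str) or not source.startswith("./"):
            continue
        if source.startswith("./external_plugins/"):
            continue
        plugin_path = root / source / ".claude-plugin" / "plugin.json"
        plugin = json.loads(plugin_path.read_text(encoding="utf-8"))
        drift.extend(
            (entry["name"], field)
            for field in SYNCED_FIELDS
            if entry.get(field) != plugin.get(field)
        )
    return drift
```

Call `find_drift(".")` from the repo root; an empty list means nothing differs.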

### Skill names in prose must be canonical

When a `SKILL.md` (especially `customize` or `cold-start-interview`) tells the
user "run `/foo`," `foo` must be the actual `skills/<foo>/` directory name.
Short forms like `/triage` for `/use-case-triage` look right in prose but are
dead commands: the user types them and nothing happens. References to Claude Code
built-ins (`/mcp`, `/plugin`) and to other plugins (`/<other-plugin>:<skill>`)
are fine.
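
A rough way to find dead commands, assuming slash commands appear in prose as
backticked tokens with no arguments. The helpers are hypothetical and
`BUILTINS` lists only the two built-ins named above, so extend it as needed.

```python
import re
from pathlib import Path

# Assumption: commands are written as a single backticked token, e.g. `/foo`.
COMMAND_RE = re.compile(r"`/([a-z0-9][a-z0-9:-]*)`")
BUILTINS = {"mcp", "plugin"}  # not exhaustive


def skill_names(plugin_dir):
    """Hypothetical helper: canonical names are the skills/<name>/ directories."""
    return {p.parent.name for p in Path(plugin_dir).glob("skills/*/SKILL.md")}


def dead_commands(text, known_skills):
    """Hypothetical helper: commands that are not a skill, built-in, or namespaced."""
    found = set(COMMAND_RE.findall(text))
    return sorted(
        cmd for cmd in found
        if ":" not in cmd and cmd not in BUILTINS and cmd not in known_skills
    )
```

Treat hits as candidates for review: a backticked path such as `/tmp` matches
the same pattern.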

### Plugin CLAUDE.md is a template, not project context

Each `<plugin>/CLAUDE.md` is a practice-profile template that the
`cold-start-interview` skill copies to `~/.claude/plugins/config/claude-for-legal/<plugin>/CLAUDE.md`
on the user's machine. It is *not* loaded as project context when the plugin is
installed — `claude plugin validate` warns about this and the warning is
expected. Don't "fix" it by moving the content into a skill.
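
The copy step amounts to roughly the following. This only illustrates where the
template ends up and is not the skill's own logic: `install_profile` is a
hypothetical helper.

```python
import shutil
from pathlib import Path


def install_profile(plugin_dir, home=None):
    """Hypothetical helper: copy <plugin>/CLAUDE.md to the per-user config path."""
    plugin_dir = Path(plugin_dir).resolve()
    home = Path(home) if home is not None else Path.home()
    config_root = home / ".claude" / "plugins" / "config" / "claude-for-legal"
    dest = config_root / plugin_dir.name / "CLAUDE.md"
    dest.parent.mkdir(parents=True, exist_ok=True)
    shutil.copyfile(plugin_dir / "CLAUDE.md", dest)
    return dest
```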

### `external_plugins/` is vendor-maintained

Plugins under `external_plugins/` are built and maintained by the vendor
(`README.md` has the policy). Don't change vendor-authored content without
checking with the vendor first. Whitespace normalization and formatting are
usually fine, since the vendor lands changes via PR rather than mirroring a fork.
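
A small sketch of that distinction, assuming "whitespace-only" means the
sequence of whitespace-separated tokens is unchanged. `needs_vendor_signoff` is
a hypothetical helper and takes repo-relative paths.

```python
from pathlib import PurePosixPath


def needs_vendor_signoff(path, old_text, new_text):
    """Hypothetical helper: True if a vendor file changed beyond whitespace."""
    in_vendor_tree = PurePosixPath(path).parts[:1] == ("external_plugins",)
    # Assumption: identical token sequences mean a whitespace-only change.
    return in_vendor_tree and old_text.split() != new_text.split()
```

Indentation carries meaning in YAML, so a `False` result there still deserves a
look at the diff.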

### Formatting

- 2-space indent in all JSON files, including `.mcp.json`.
- Final newline at end of every text file.
- No trailing whitespace.
- Markdown tables: pipe-aligned columns are nice but not required; just keep
  the column count consistent.
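
The first three rules are mechanical enough to script. In this sketch
`formatting_problems` is a hypothetical helper, and "2-space indent" is assumed
to mean no tabs, an even width, and at most two extra spaces per nested line.
Tables are not checked.

```python
def formatting_problems(filename, text):
    """Hypothetical helper: list formatting problems in one file's contents."""
    problems = []
    if text and not text.endswith("\n"):
        problems.append("missing final newline")
    previous = 0  # indent width of the previous non-blank JSON line
    for number, line in enumerate(text.split("\n"), start=1):
        if line != line.rstrip():
            problems.append(f"line {number}: trailing whitespace")
        if filename.endswith(".json") and line.strip():
            indent = line[: len(line) - len(line.lstrip())]
            # Assumption: no tabs, even width, and nesting adds at most two spaces.
            if "\t" in indent or len(indent) % 2 or len(indent) - previous > 2:
                problems.append(f"line {number}: not 2-space indented")
            previous = len(indent)
    return problems
```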

## Cookbooks

Each `managed-agent-cookbooks/<name>/` has `agent.yaml` (the orchestrator),
`subagents/*.yaml` (the leaves), `steering-examples.json`, and `README.md`.
`scripts/lint-tool-scope.py` enforces two rules:

1. The orchestrator gets local-only tools (`read`, `grep`, `glob`,
   `agent_toolset`); MCP and write tools belong to specific subagent leaves.
2. The README's security table and the `agent.yaml` comments must match what
   the YAML actually grants. Don't claim a tool a subagent doesn't have.
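
Both rules reduce to set comparisons once tool names are extracted. The sketch
below is not the code in `lint-tool-scope.py`: the helpers are hypothetical, and
it assumes the YAML grants and the README table have already been parsed into
plain lists of tool names per agent.

```python
LOCAL_ONLY = {"read", "grep", "glob", "agent_toolset"}


def over_granted(orchestrator_tools):
    """Hypothetical helper for rule 1: tools the orchestrator should not hold."""
    return sorted(set(orchestrator_tools) - LOCAL_ONLY)


def claim_mismatches(claimed, granted):
    """Hypothetical helper for rule 2: compare documented tools with YAML grants.

    Assumption: both arguments map an agent name to a list of tool names.
    """
    mismatches = {}
    for agent in sorted(set(claimed) | set(granted)):
        documented = set(claimed.get(agent, []))
        actual = set(granted.get(agent, []))
        if documented != actual:
            mismatches[agent] = {
                "claimed_only": sorted(documented - actual),  # docs overstate
                "granted_only": sorted(actual - documented),  # docs understate
            }
    return mismatches
```

An allowlist fits rule 1 because any tool outside the four names is flagged by
default, including MCP tools added later.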

## Things to leave alone

- `.gitignore` files differ slightly across plugins. This is probably
  intentional; ask before unifying them.
- `hooks/hooks.json` is missing in two plugins. Hooks are optional; the missing
  files are not a bug.
- `references/` lives only at the repo root and is not shipped inside any plugin
  directory. Several plugin `CLAUDE.md` templates reference it as if it were.
  That's a known gap; don't silently move the directory to close it.
