# Code of Conduct

## Our commitment

We are committed to providing a welcoming and respectful environment for everyone who participates in this project, regardless of age, body size, disability, ethnicity, gender identity and expression, level of experience, nationality, personal appearance, race, religion, or sexual identity and orientation.

## Expected behavior

* Use welcoming and inclusive language.
* Respect differing viewpoints and experiences.
* Accept constructive criticism gracefully.
* Focus on what is best for the community and the project.
* Show empathy toward other community members.

## Unacceptable behavior

* Harassment (public or private), intimidation, or discrimination in any form.
* Trolling, insulting or derogatory comments, and personal or political attacks.
* Publishing others' private information without their explicit permission.
* Other conduct that could reasonably be considered inappropriate in a professional setting.

## Scope

This Code of Conduct applies to all project spaces, including issues, pull requests, discussions, and any other communication channels associated with the project. It also applies when an individual represents the project in public spaces.

## Reporting

If you experience or witness unacceptable behavior, contact a project maintainer directly through GitHub, or open an issue if the report does not need to be private. All reports will be reviewed promptly and treated as confidentially as the reporting channel allows.

## Enforcement

Participants who violate this Code of Conduct may be warned, temporarily banned, or permanently barred from participating in the project, as determined by the project maintainers. Maintainers who do not follow or enforce this Code of Conduct may face the same consequences.

## Attribution

This Code of Conduct is adapted from the Contributor Covenant, version 2.1.
