# Contributing to Claude for Legal

Notes for anyone writing or editing a plugin in this repo. Keep this file short:
it covers the design principles that matter most for output quality, and it is
not a style guide.

## Before your first PR

Sign the CLA. The first time you open a pull request, the CLA Assistant bot will
comment with a link to the [CLA](CLA.md) and ask you to confirm. Reply with
`I have read the CLA Document and I hereby sign the CLA` and the check will pass.
You only need to do this once.

## Design principle: SKILL.md encodes the right behavior; CLAUDE.md guardrails are the net

Every plugin in this repo ships with two layers of instruction:

1. **`<plugin>/skills/<skill>/SKILL.md`**: what this specific skill does, step by
   step. This is the narrow, task-specific scaffold.
2. **`<plugin>/CLAUDE.md`**: the practice profile and the shared guardrails
   ("Scaffolding, not blinders," source-tag discipline, "verify user-stated legal
   facts," premise verification, destination check, cross-skill severity floor,
   pre-flight citation banner). This is the wide, plugin-level safety net.

**If a skill's correct output depends on a CLAUDE.md guardrail catching a
mistake the SKILL.md would have made, that's a design smell.** The SKILL.md
should tell the model what to do directly; the guardrails should catch what the
SKILL.md missed. Every time a guardrail has to rescue a skill, we're relying on
the guardrail firing consistently. With a bad run, a weaker model, a terser
prompt, or a future editor who reads only the skill text, the rescue doesn't
happen.

**Rule of thumb: if a QA test passes only because a guardrail fired, add the
behavior to the SKILL.md directly.** The guardrail stays (belt and suspenders),
but the skill now carries the knowledge it needs on its own.
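
One way to check this rule, as a minimal sketch: run the same QA case with and
without the guardrail text and compare the results. `needs_skill_fix`,
`fake_run`, and `passes` are hypothetical names, not part of this repo's
tooling, and the stub stands in for a real model call.

```python
from typing import Callable


def needs_skill_fix(
    run: Callable[[str, str], str],
    passes: Callable[[str], bool],
    skill: str,
    guardrails: str,
) -> bool:
    """Hypothetical helper: True if the case passes only with the guardrails."""
    with_net = passes(run(skill, guardrails))
    without_net = passes(run(skill, ""))  # same case, guardrail text removed
    return with_net and not without_net


def fake_run(skill: str, guardrails: str) -> str:
    # Assumption: a stub that echoes its instructions, in place of a model call.
    return skill + "\n" + guardrails


def passes(output: str) -> bool:
    # Hypothetical QA check: the output must mention the required behavior.
    return "required step" in output


smell = needs_skill_fix(fake_run, passes, "do the task", "add the required step")
fixed = needs_skill_fix(
    fake_run, passes, "do the task, then the required step", "add the required step"
)
```

Real model output varies between runs, so a single comparison is weak evidence;
repeating it several times would be more informative.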

Examples of this rule in practice:

- A design patent question should not pass an infringement triage only because
  "Scaffolding, not blinders" lets the model override the utility-patent
  workflow. The skill should branch on the D-prefix itself and route to the
  ordinary-observer test.
- A renewal cancel-by date that falls on a Sunday should not be calendared
  correctly only because the user thought to ask about weekdays. The register
  schema and the Mode 2 output should carry the business-day roll-back
  themselves.
- An FLSA back-pay computation should not get the regular-rate formula right
  only because the model happens to remember §207(e). The skill should have a
  §207(e) checklist that forces the inclusions, the 0.5× vs. 1.5× posture, the
  liquidated-damages doubling, and the statute-of-limitations (SOL) lookback
  into every answer.
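
The D-prefix branch and the business-day roll-back are mechanical enough to
state exactly, which is the level of precision a skill should aim for. A minimal
sketch, assuming a Monday-to-Friday business week and a caller-supplied holiday
set; the function names, route labels, and patent numbers are hypothetical.

```python
import re
from datetime import date, timedelta


def triage_route(patent_number: str) -> str:
    """Hypothetical router: a D-prefixed number skips the utility workflow."""
    # Assumption: an optional "US" may come before the D prefix.
    if re.match(r"(US)?\s*D\s*\d", patent_number.strip(), re.IGNORECASE):
        return "ordinary-observer"
    return "utility-workflow"


def roll_back(day: date, holidays: frozenset = frozenset()) -> date:
    """Hypothetical helper: step back to the latest business day on or before `day`."""
    # weekday() is 5 for Saturday and 6 for Sunday.
    while day.weekday() >= 5 or day in holidays:
        day -= timedelta(days=1)
    return day


route = triage_route("US D123,456")      # placeholder number
cancel_by = roll_back(date(2025, 6, 1))  # a Sunday, so Friday 2025-05-30
```

Rolling back rather than forward errs toward acting early. What counts as a
business day still depends on the notice clause.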

## A few concrete things that follow

- **Put the doctrine in the skill.** If a skill's mode covers patents, cover
  design patents. If it covers overtime, cover the regular-rate formula. Write
  out the actual checklist, not an "and also think about" pointer.
- **Attach provenance tags to numbers, not to paragraphs.** `[model calculation
  — verify against the notice clause]` next to the date; `[verify — consult
  wage-and-hour counsel before asserting or paying]` on the line where the back-pay
  number appears. Tags on surrounding prose get lost; tags on the load-bearing
  digit do not.
- **Make the decline pathway a scaffold, not an escape hatch.** If the right
  answer to some category of question is "I decline to compute," bake that into
  the skill as a hard gate. `legal-clinic`'s `/deadlines` do-not-compute rule is
  the pattern: stated plainly, non-overridable, owned by the skill.
- **Write the gate heading so the gate is default-on.** If there is an
  exemption, phrase the heading as the gate and narrow the exemption in a
  sub-bullet, not the other way around. A load-bearing parenthetical is a bug
  waiting to be reintroduced by the next edit.
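
A minimal sketch of how a default-on gate and a number-level tag might fit
together. It assumes a single workweek, a 40-hour overtime threshold, and pay
already filtered through a §207(e) checklist, and it leaves out the limitations
lookback. The function names, category labels, and dollar figures are
hypothetical, and the arithmetic is simplified for illustration.

```python
from decimal import Decimal
from typing import Callable

# The provenance tag quoted in this guide; \u2014 is its dash character.
VERIFY_TAG = "[verify \u2014 consult wage-and-hour counsel before asserting or paying]"

# Hypothetical exemption list: any category not named here is declined.
COMPUTE_EXEMPTIONS = {"flsa-back-pay"}


def gated(category: str, compute: Callable[[], str]) -> str:
    """Default-on gate: decline unless the category is explicitly exempt."""
    if category not in COMPUTE_EXEMPTIONS:
        return "I decline to compute."
    return compute()


def back_pay_line(pay: Decimal, hours: Decimal, covers_all_hours: bool) -> str:
    """Hypothetical one-week calculation with the tag on the number's own line."""
    overtime = max(hours - 40, Decimal(0))
    if covers_all_hours:
        # Straight time was paid for every hour, so only the 0.5x premium is owed.
        rate, multiplier = pay / hours, Decimal("0.5")
    else:
        # Assumption: the pay covered 40 hours, so overtime is owed at 1.5x.
        rate, multiplier = pay / 40, Decimal("1.5")
    unpaid = rate * multiplier * overtime
    doubled = unpaid * 2  # liquidated damages equal to the unpaid amount
    return f"${unpaid:.2f} unpaid, ${doubled:.2f} with liquidated damages {VERIFY_TAG}"


line = gated("flsa-back-pay", lambda: back_pay_line(Decimal(1000), Decimal(50), True))
declined = gated("filing-deadline", lambda: "never reached")
```

Because the gate lists exemptions rather than prohibitions, a category nobody
anticipated is declined by default.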

## Workflow notes

- **Read the plugin's `CLAUDE.md` before editing any skill in that plugin.** The
  practice profile, the integrations table, the shared guardrails, and the
  decision-posture statement all shape what the skill should say and omit.
- **Bump the plugin version on a material change.** Use a patch bump for
  behavior additions and a minor bump for new skills or new required inputs.
- **Run the validators.** `scripts/validate.py` and `scripts/lint-tool-scope.py`
  check the structural invariants the plugin loader depends on.
- **Do not remove the shared guardrails from CLAUDE.md.** The net stays. The
  goal is a skill that doesn't need the net, not a plugin without one.
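
The version-bump rule can be sketched as follows, assuming versions take the
form `MAJOR.MINOR.PATCH` and that a minor bump resets the patch number. The
`bump` helper and its change labels are hypothetical, not part of `scripts/`.

```python
def bump(version: str, change: str) -> str:
    """Hypothetical helper: map a kind of change to the next version string."""
    # Assumption: three dot-separated integers, MAJOR.MINOR.PATCH.
    major, minor, patch = (int(part) for part in version.split("."))
    if change in ("new-skill", "new-required-input"):
        return f"{major}.{minor + 1}.0"  # minor bump, patch reset to zero
    if change == "behavior-addition":
        return f"{major}.{minor}.{patch + 1}"  # patch bump
    raise ValueError(f"unclassified change: {change}")


after_checklist = bump("1.2.3", "behavior-addition")  # "1.2.4"
after_new_skill = bump("1.2.3", "new-skill")          # "1.3.0"
```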
