# Quick Start

**60 seconds.** These steps take you from install to your first plugin command.

## Install in Claude Cowork

1. [Install Claude Desktop](https://claude.com/download).
2. Get access to Claude Cowork.
3. Follow the instructions in the video below:

https://github.com/user-attachments/assets/51394f0a-5277-4fe2-b81c-5c5e9ac876b5

## Install in Claude Code

1. **Open Claude Code** (in your terminal) or **Claude Cowork** (the desktop app). Not sure which you have? If you have a terminal window open with Claude in it, that's Claude Code.

2. **Add the marketplace.** In Claude Code, type `/plugin marketplace add ` (with a space at the end), then **drag the unzipped `claude-for-legal` folder onto the terminal window** to fill in the path. Press Enter.

   (Or type the full path: `/plugin marketplace add /Users/you/Desktop/claude-for-legal`)

3. **Install your plugin.** Pick the one that matches your work from the table below, then run this command with that plugin's name in place of `privacy-legal`:
   ```
   /plugin install privacy-legal@claude-for-legal
   ```

4. **⚠️ Restart Claude Code.** Close and reopen. This step is not optional — the plugin isn't live until you restart.

5. **Run setup.** It takes 2 minutes (quick start) or 10-15 minutes (full). Replace `privacy-legal` with the plugin you installed:
   ```
   /privacy-legal:cold-start-interview
   ```

6. **Connect a research tool.** Without one, citations are flagged as unverified. In Cowork: Settings → Connectors → add CourtListener. In Claude Code: the plugin already lists the research MCP (Model Context Protocol) server in its config; you'll be prompted to authorize it the first time a skill needs it.
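
If you're setting up several plugins or machines, a small script can print the exact text to type for steps 2, 3, and 5. This is a minimal sketch, not part of the plugins: the helper name `install_commands` is hypothetical, and the folder path is the placeholder from step 2. It only builds strings, so you still type each command into Claude Code yourself.

```python
def install_commands(plugin, marketplace_path):
    """Hypothetical helper: return the slash commands for steps 2, 3, and 5."""
    return [
        f"/plugin marketplace add {marketplace_path}",  # step 2
        f"/plugin install {plugin}@claude-for-legal",   # step 3
        f"/{plugin}:cold-start-interview",              # step 5, after the restart
    ]


if __name__ == "__main__":
    # Placeholder path: swap in wherever you unzipped the folder.
    add, install, setup = install_commands(
        "privacy-legal", "/Users/you/Desktop/claude-for-legal"
    )
    print(add)
    print(install)
    print("(restart Claude Code)")  # step 4 is manual
    print(setup)
```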

## Install user-scoped, not project-scoped

When you run `/plugin install`, you may be asked whether to install for this project only or for all projects (user scope). **Pick user scope.**

It's counterintuitive: project scope feels safer. But project scope blocks the plugin from reading files outside the project folder — your outlines in Downloads, your contract in Documents, your client file in Dropbox. Most skills need to read your files. User scope doesn't give the plugin any extra access to your files — the plugin can only read files you explicitly point it at or that are in the current directory. It just means the plugin works from any folder instead of one.

If you already installed project-scoped and want to switch: `/plugin uninstall <plugin>`, then `/plugin install <plugin>@claude-for-legal` from your home directory.
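
Not sure whether a file counts as "outside the project folder"? This minimal sketch checks plain path containment. The helper name `is_inside` and both example paths are hypothetical, and it assumes "inside" means "somewhere under the folder"; it is not how Claude Code enforces scope.

```python
from pathlib import Path


def is_inside(project_dir, file_path):
    """Hypothetical helper: True if file_path is project_dir or sits under it."""
    # expanduser() expands "~"; resolve() removes ".." and follows symlinks.
    project = Path(project_dir).expanduser().resolve()
    target = Path(file_path).expanduser().resolve()
    # Compare whole path components, so "matter" doesn't match "matter-old".
    return target == project or project in target.parents


if __name__ == "__main__":
    # Hypothetical paths for illustration only.
    print(is_inside("~/matters/acme", "~/matters/acme/nda.docx"))
    print(is_inside("~/matters/acme", "~/Downloads/outline.pdf"))
```

A `False` result marks the kind of file a project-scoped install would be blocked from reading.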

## Which plugin is for me?

| You are a… | Install… | First command |
|---|---|---|
| Privacy lawyer / DPO | `privacy-legal` | `/privacy-legal:use-case-triage` |
| Commercial / contracts lawyer | `commercial-legal` | `/commercial-legal:review` |
| Corporate / M&A lawyer | `corporate-legal` | `/corporate-legal:diligence-issue-extraction` |
| Employment lawyer / HR counsel | `employment-legal` | `/employment-legal:wage-hour-qa` |
| Product counsel | `product-legal` | `/product-legal:is-this-a-problem` |
| IP lawyer / patent agent | `ip-legal` | `/ip-legal:clearance` |
| Litigator (in-house or firm) | `litigation-legal` | `/litigation-legal:matter-intake` |
| Regulatory / compliance counsel | `regulatory-legal` | `/regulatory-legal:reg-feed-watcher` |
| AI governance lead | `ai-governance-legal` | `/ai-governance-legal:use-case-triage` |
| Clinic supervisor (law school) | `legal-clinic` | `/legal-clinic:cold-start-interview` |
| Law student | `law-student` | `/law-student:cold-start-interview` |
| Legal ops / looking for skills | `legal-builder-hub` | `/legal-builder-hub:registry-browser` |

## What you're installing

Each plugin learns your playbook through a setup interview and writes it to a practice profile file (`~/.claude/plugins/config/claude-for-legal/<plugin>/CLAUDE.md`), which every skill in that plugin reads. The profile is yours: edit it, re-run setup, or tell a skill to update it.
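
To find a profile, or to check whether one exists yet, you can build that path directly. This is a minimal sketch: the helper names `profile_path` and `has_profile` are hypothetical, and it only checks that the file exists. For `privacy-legal`, a file that still contains `[PLACEHOLDER]` markers or a `<!-- SETUP PAUSED AT: -->` comment means setup wasn't finished.

```python
from pathlib import Path


def profile_path(plugin, home=None):
    """Hypothetical helper: where the plugin's practice profile should live."""
    base = Path.home() if home is None else Path(home)
    return base / ".claude" / "plugins" / "config" / "claude-for-legal" / plugin / "CLAUDE.md"


def has_profile(plugin, home=None):
    """Hypothetical helper: True if the profile file exists."""
    return profile_path(plugin, home).is_file()


if __name__ == "__main__":
    name = "privacy-legal"
    if has_profile(name):
        print(f"Profile found: {profile_path(name)}")
    else:
        print(f"No profile yet. Run /{name}:cold-start-interview")
```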

**Every output is a draft for attorney review.** The plugins flag what they're unsure about, mark citations by source, and gate anything irreversible. A lawyer reviews, verifies, and takes responsibility. The plugins make that review faster; they don't replace it.

## What's in the box

12 practice-area plugins, 5 managed-agent cookbooks, 16+ connectors. The full reference is in [README.md](README.md).

## Stuck?

- **"Command not found"** after install → you forgot step 4. Restart Claude Code.
- **"Run setup first"** → run `/<plugin>:cold-start-interview` before any other command.
- **Citations flagged `[verify]`** → connect a research tool (step 6). Without one, every cite is from training data, not a current database.
- **"I can't read [file]"** → most often this means the plugin is project-scoped and the file is outside the project folder. See "Install user-scoped, not project-scoped" above — reinstall user-scoped or move the file into the project folder.
- **The plugin doesn't do X** → run `/legal-builder-hub:related-skills-surfacer` to find a better match, or check the plugin's README for "What this plugin does not do."
