# Claude for Legal

Reference agents, skills, and data connectors for the legal workflows we see most — in-house commercial, privacy, product, corporate, employment, litigation, regulatory, AI governance, IP, and the learning side of the practice (law school clinics and students).

> **New here?** Start with [QUICKSTART.md](QUICKSTART.md) — install in 60 seconds. This README is the full reference.

Everything here is available **two ways from one source**: install it as a [Claude Cowork](https://claude.com/product/cowork) or [Claude Code](https://claude.com/product/claude-code) plugin, or deploy it through the [Claude Managed Agents API](https://docs.claude.com/en/api/managed-agents) behind your own workflow engine. Same system prompt, same skills — you choose where it runs.

## Getting Started in Cowork

1. [Install Claude Desktop](https://claude.com/download)
2. Get access to Claude Cowork
3. Follow the instructions in the video below:

https://github.com/user-attachments/assets/51394f0a-5277-4fe2-b81c-5c5e9ac876b5

> [!IMPORTANT]
> **Every output from these plugins is a draft for attorney review — not legal advice, not a legal conclusion, not a substitute for a lawyer.** They are built with guardrails that reflect that: source attribution on every citation, conservative defaults on privilege and subjective legal calls, jurisdiction assumptions surfaced, and explicit gates before anything is filed, sent, or relied on. A lawyer reviews, verifies, and takes professional responsibility for anything that leaves the building. These plugins make that review faster; they do not replace it.
>
> **These plugins do not represent Anthropic's legal positions.** They are tools that help lawyers analyze issues. Where a skill includes a checklist item, a suggested framework, a risk flag, or a characterization of case law or regulatory guidance, that is an aid to the reviewing attorney's own analysis, not a statement of Anthropic's view of the law. The law in many of these areas is unsettled and evolving. The attorney using the plugin — not the plugin, and not Anthropic — is responsible for the legal positions taken in their work product.

What's in the repo:

- **Practice-area plugins** covering in-house, firm, and academic legal work — each one built around a cold-start interview that learns your playbook and a `CLAUDE.md` practice profile that every skill reads from.
- **Managed-agent cookbooks** for the scheduled, eyes-on-the-feed workflows (renewal watcher, docket watcher, regulatory feed monitor, diligence grid, launch radar).
- **MCP connectors** across general productivity (Slack, Google Drive, Box) and legal-specific systems (Ironclad, DocuSign, iManage, Everlaw, CourtListener, and more).
- **[Named agents](#agents)** — end-to-end workflow agents (Vendor Agreement Reviewer, DSAR Responder, Termination Reviewer, Claim Chart Builder, …) with job-style names and a single command to run each one.

## Agents

Each agent is named for the workflow it runs. Agents are the most common entry point: start with the ones that match your work, then tune the underlying skill, the practice profile, and the connectors to how your team works.

| Agent | What it does | Plugin | Command |
|---|---|---|---|
| **Vendor Agreement Reviewer** | Reviews a vendor MSA against your playbook and produces a redline memo | `commercial-legal` | `/commercial-legal:review` |
| **NDA Triager** | GREEN/YELLOW/RED triage of inbound NDAs so only the hard ones hit a lawyer's desk | `commercial-legal` | `/commercial-legal:review` |
| **Amendment Tracer** | Traces how a contract has changed across its base agreement and every amendment | `commercial-legal` | `/commercial-legal:amendment-history` |
| **Renewal Watcher** | Scans the contract register for cancel-by and renewal deadlines | `commercial-legal` | scheduled agent |
| **Deal Debrief** | Weekly sweep of signed agreements with playbook deviations — prompts the attorney to log context while memory is fresh | `commercial-legal` | scheduled agent |
| **Playbook Monitor** | Watches the deviation log and proposes playbook updates when a clause has drifted | `commercial-legal` | scheduled agent |
| **Escalation Router** | Routes contract issues to the right approver and drafts the ask | `commercial-legal` | `/commercial-legal:escalation-flagger` |
| **Tabular Diligence Review** | Tabular review over a data room with one row per document and every cell cited | `corporate-legal` | `/corporate-legal:tabular-review` |
| **Issue Extractor** | Reads VDR documents and extracts issues per house categories and materiality thresholds | `corporate-legal` | `/corporate-legal:diligence-issue-extraction` |
| **Board Consent Drafter** | Drafts unanimous written consents in house format with precedent search | `corporate-legal` | `/corporate-legal:written-consent` |
| **Material Contracts Schedule Builder** | Builds the disclosure schedule from diligence findings against the purchase-agreement threshold | `corporate-legal` | `/corporate-legal:material-contract-schedule` |
| **Entity Compliance Tracker** | Computes filing deadlines across jurisdictions and entity types, runs health audits | `corporate-legal` | `/corporate-legal:entity-compliance` |
| **Closing Checklist Driver** | Tracks every condition, consent, document, and filing blocking close | `corporate-legal` | `/corporate-legal:closing-checklist` |
| **Integration Runbook** | Phased post-closing integration plan with consent tracking and weekly status | `corporate-legal` | `/corporate-legal:integration-management` |
| **Data Room Watcher** | Monitors the VDR for new uploads and posts closing checklist status on schedule | `corporate-legal` | scheduled agent |
| **Termination Reviewer** | Runs a proposed termination against jurisdiction-specific risk flags | `employment-legal` | `/employment-legal:termination-review` |
| **Hire Reviewer** | Reviews offer letters and restrictive covenants with a jurisdiction check | `employment-legal` | `/employment-legal:hiring-review` |
| **Worker Classification Screener** | Tests a proposed engagement against the controlling state test | `employment-legal` | `/employment-legal:worker-classification` |
| **Leave Tracker** | Monitors open leaves with FMLA/CFRA/PFL/ADA deadlines and decision-point alerts | `employment-legal` | scheduled agent |
| **Investigation Lead** | Opens, tracks, adds to, and summarizes internal investigation matters | `employment-legal` | `/employment-legal:investigation-open` |
| **Policy Drafter** | Drafts employment policies with state supplements where law differs | `employment-legal` | `/employment-legal:policy-drafting` |
| **International Expansion Planner** | Kicks off EOR-vs-entity planning and outside-counsel briefing for a new country | `employment-legal` | `/employment-legal:expansion-kickoff` |
| **Wage & Hour Q&A** | Jurisdiction-aware employment Q&A for the "quick question" channel | `employment-legal` | `/employment-legal:wage-hour-qa` |
| **DSAR Responder** | Drafts DSAR acknowledgments and substantive responses within statutory timelines | `privacy-legal` | `/privacy-legal:dsar-response` |
| **DPA Reviewer** | Reviews a DPA against your playbook as controller or processor | `privacy-legal` | `/privacy-legal:dpa-review` |
| **PIA Generator** | Generates a Privacy Impact Assessment in house format for a new feature or activity | `privacy-legal` | `/privacy-legal:pia-generation` |
| **Privacy Triager** | Decides whether a processing activity needs a PIA, a mandatory GDPR DPIA, or can proceed | `privacy-legal` | `/privacy-legal:use-case-triage` |
| **Privacy Reg Gap Checker** | Diffs a new or changed regulation against current privacy policy and practice | `privacy-legal` | `/privacy-legal:reg-gap-analysis` |
| **Privacy Policy Monitor** | Sweeps saved PIAs, DPA reviews, and triage results for policy drift | `privacy-legal` | `/privacy-legal:policy-monitor` |
| **Launch Reviewer** | Reviews a product launch against your risk calibration | `product-legal` | `/product-legal:launch-review` |
| **Marketing Claims Checker** | Flags copy that needs substantiation, reframing, or cutting | `product-legal` | `/product-legal:marketing-claims-review` |
| **"Is this a problem?" Triage** | Fast answer for the quick Slack question — pattern-matches your calibration | `product-legal` | `/product-legal:is-this-a-problem` |
| **Launch Watcher** | Watches the launch tracker for upcoming launches that need legal review | `product-legal` | scheduled agent |
| **Reg Feed Watcher** | Polls regulatory feeds and writes the Monday-morning digest | `regulatory-legal` | scheduled agent |
| **On-demand Reg Check** | Checks regulatory feeds now and reports what's new since the last check | `regulatory-legal` | `/regulatory-legal:reg-feed-watcher` |
| **Policy Diff** | Diffs a specific regulatory change against the indexed policy library | `regulatory-legal` | `/regulatory-legal:policy-diff` |
| **Gap Tracker** | Tracks open gaps: what's flagged and not yet closed | `regulatory-legal` | `/regulatory-legal:gaps` |
| **Policy Redrafter** | Marked-up policy redraft closing a gap — a proposal for the policy owner's review, not a direct edit to source documents | `regulatory-legal` | `/regulatory-legal:policy-redraft` |
| **NPRM Comment Tracker** | Reviews open NPRM comment periods, logs decisions, tracks deadlines | `regulatory-legal` | `/regulatory-legal:comments` |
| **AI Use Case Triager** | Classifies proposed AI use cases against your registry | `ai-governance-legal` | `/ai-governance-legal:use-case-triage` |
| **AI Impact Assessor** | Runs an AIA across the regimes in scope | `ai-governance-legal` | `/ai-governance-legal:aia-generation` |
| **Vendor AI Reviewer** | Reviews vendor AI terms for training-on-data, liability, model-change, and policy gaps | `ai-governance-legal` | `/ai-governance-legal:vendor-ai-review` |
| **AI Reg Gap Checker** | Diffs a new AI regulation against your current governance posture | `ai-governance-legal` | `/ai-governance-legal:reg-gap-analysis` |
| **AI Policy Monitor** | Sweeps saved AIAs, triage results, and vendor reviews for AI-policy drift | `ai-governance-legal` | `/ai-governance-legal:policy-monitor` |
| **Trademark Clearance Screener** | First-pass clearance with knockout check and confusion heuristics | `ip-legal` | `/ip-legal:clearance` |
| **Cease & Desist Drafter** | Drafts or triages a C&D, calibrated to your enforcement posture | `ip-legal` | `/ip-legal:cease-desist` |
| **DMCA Takedown** | Drafts a takedown, triages one received, or drafts a §512(g) counter-notice | `ip-legal` | `/ip-legal:takedown` |
| **OSS Compliance Checker** | Classifies open source licenses against your deployment model | `ip-legal` | `/ip-legal:oss-review` |
| **FTO Triager** | Structured first look at potentially blocking patents — triage, not an opinion | `ip-legal` | `/ip-legal:fto-triage` |
| **Infringement Triager** | Triage across TM / copyright / patent / trade secret — factors, not a finding | `ip-legal` | `/ip-legal:infringement-triage` |
| **IP Clause Reviewer** | Reviews assignment, ownership, license grants, warranties, and indemnities | `ip-legal` | `/ip-legal:ip-clause-review` |
| **IP Portfolio Tracker** | Tracks registrations, renewals, maintenance fees, and use declarations | `ip-legal` | `/ip-legal:portfolio` |
| **IP Renewal Watcher** | Scheduled deadline report from the IP portfolio register | `ip-legal` | scheduled agent |
| **Claim Chart Builder** | Element-by-element claim chart, patent or civil cause of action | `litigation-legal` | `/litigation-legal:claim-chart` |
| **Docket Watcher** | Monitors court dockets for filings and deadlines | `litigation-legal` | scheduled agent |
| **Demand Letter Drafter** | Drafts a demand with FRE 408 awareness and a send gate | `litigation-legal` | `/litigation-legal:demand-draft` |
| **Demand Intake** | Pre-drafting context gathering — parties, facts, basis, leverage, privilege | `litigation-legal` | `/litigation-legal:demand-intake` |
| **Demand Received Triage** | Triages an inbound demand — options, portfolio cross-check, handoff | `litigation-legal` | `/litigation-legal:demand-received` |
| **Subpoena Triage** | Classifies, scopes, and plans compliance with a new subpoena | `litigation-legal` | `/litigation-legal:subpoena-triage` |
| **Chronology Builder** | Builds or updates a chronology from declared sources and uploads | `litigation-legal` | `/litigation-legal:chronology` |
| **Deposition Prep** | Builds a deposition outline tied to case theory with docs and impeachment | `litigation-legal` | `/litigation-legal:deposition-prep` |
| **Brief Section Drafter** | Drafts a brief section in house style, consistent with case theory | `litigation-legal` | `/litigation-legal:brief-section-drafter` |
| **Privilege Log Reviewer** | First-pass privilege log review — obvious calls + flags for attorney review | `litigation-legal` | `/litigation-legal:privilege-log-review` |
| **Legal Hold** | Issues, refreshes, releases, or reports on legal holds | `litigation-legal` | `/litigation-legal:legal-hold` |
| **Matter Intake** | Uniform intake for a new matter: writes `matter.md` and `history.md`, appends to the log | `litigation-legal` | `/litigation-legal:matter-intake` |
| **Matter Briefing** | Deep briefing on one matter — ready for a GC or outside counsel call | `litigation-legal` | `/litigation-legal:matter-briefing` |
| **Portfolio Status** | Reports risk distribution, upcoming deadlines, and stale matters | `litigation-legal` | `/litigation-legal:portfolio-status` |
| **Outside Counsel Status** | Generates weekly status-request drafts across the active portfolio | `litigation-legal` | `/litigation-legal:oc-status` |
| **Clinic Intake** | Structured client intake with cross-area issue spotting and conflict flags | `legal-clinic` | `/legal-clinic:client-intake` |
| **Case Memo Scaffold** | IRAC-scaffolded case analysis memo with research gaps flagged | `legal-clinic` | `/legal-clinic:memo` |
| **Research Roadmap** | Statutes to check, case law areas, Westlaw search terms — leads, not cites | `legal-clinic` | `/legal-clinic:research-start` |
| **Clinic Deadline Tracker** | Adds, reports, updates, and closes case deadlines with malpractice-aware warnings | `legal-clinic` | `/legal-clinic:deadlines` |
| **Case Status Summarizer** | Case status by audience — client, professor, or court-ready | `legal-clinic` | `/legal-clinic:status` |
| **Client Letter Drafter** | Routine client correspondence — appointment confirms, doc requests, updates | `legal-clinic` | `/legal-clinic:client-letter` |
| **Student Ramp** | Semester onboarding — clinic procedures, tool walkthrough, practice exercises | `legal-clinic` | `/legal-clinic:ramp` |
| **Semester Handoff** | End-of-semester case handoff memos — the mirror of ramp | `legal-clinic` | `/legal-clinic:semester-handoff` |
| **Supervisor Review Queue** | Professor's review queue (when formal review supervision is configured) | `legal-clinic` | `/legal-clinic:supervisor-review-queue` |
| **Bar Prep Coach** | Jurisdiction-aware MBE and essay practice targeted at weak subjects | `law-student` | `/law-student:bar-prep-questions` |
| **Socratic Drill Sergeant** | It asks, you answer, it pushes back — does not give you the answer | `law-student` | `/law-student:socratic-drill` |
| **IRAC Grader** | Grades your IRAC essay on structure, issue-spotting, rules, analysis | `law-student` | `/law-student:irac-practice` |
| **Case Briefer** | Briefs a case in your preferred format | `law-student` | `/law-student:case-brief` |
| **Outline Builder** | Builds or extends an outline in your format from class notes and your casebook | `law-student` | `/law-student:outline-builder` |
| **Cold Call Prep** | Predicts the professor's questions and drills you on them before class | `law-student` | `/law-student:cold-call-prep` |
| **Exam Forecaster** | Analyzes past exams from the same professor and forecasts likely emphases | `law-student` | `/law-student:exam-forecast` |
| **Legal Writing Critic** | Structural feedback on a draft — never rewrites | `law-student` | `/law-student:legal-writing` |
| **Flashcard Drillmaster** | Generates or drills flashcards using Leitner-style buckets | `law-student` | `/law-student:flashcards` |
| **Study Planner** | Long-term study plan with scheduled sessions, adaptive to session history | `law-student` | `/law-student:study-plan` |
| **Skill Registry Browser** | Searches watched registries for community legal skills | `legal-builder-hub` | `/legal-builder-hub:registry-browser` |
| **Skill Installer** | Installs a community skill with trust checks and skills QA | `legal-builder-hub` | `/legal-builder-hub:skill-installer` |
| **Skill QA** | Evaluates a skill against the Legal Skill Design Framework | `legal-builder-hub` | `/legal-builder-hub:skills-qa` |
| **Community Skill Recommender** | Suggests community skills based on recent activity in other plugins | `legal-builder-hub` | `/legal-builder-hub:related-skills-surfacer` |
| **Community Skill Updater** | Checks for updates to installed community skills | `legal-builder-hub` | `/legal-builder-hub:auto-updater` |
| **Registry Sync** | Periodic check of watched registries for new and updated skills | `legal-builder-hub` | scheduled agent |

For Managed Agents deployment (`agent.yaml`, leaf-worker subagents, steering-event examples, and per-agent security notes), see **[managed-agent-cookbooks/](./managed-agent-cookbooks)**.

## Repository Layout

```
commercial-legal/         # in-house commercial — vendor/NDA/SaaS review, renewals, escalations
corporate-legal/          # M&A diligence, closing checklists, board consents, entity compliance
employment-legal/         # hire/term review, worker classification, leave, investigations
privacy-legal/            # DPA, DSAR, PIA, privacy triage, policy monitor
product-legal/            # launch review, marketing claims, "is this a problem?" triage
regulatory-legal/         # reg feed watcher, policy diff, gap tracker, NPRM comments
ai-governance-legal/      # AI use-case triage, AIAs, vendor AI review, AI reg gap-check
ip-legal/                 # trademark clearance, FTO, C&D, DMCA, OSS, IP clauses, portfolio
litigation-legal/         # portfolio, matters, holds, demands, depo prep, claim charts
legal-clinic/             # clinic setup, student ramp, intake, deadlines, memos, handoffs
law-student/              # Socratic drilling, outlining, IRAC, bar prep, flashcards
legal-builder-hub/        # community skill discovery and install with a trust gate
external_plugins/         # partner-built plugins maintained by their vendors
  cocounsel-legal/        # Thomson Reuters — Westlaw Deep Research via the CoCounsel Legal MCP
managed-agent-cookbooks/  # Claude Managed Agent cookbooks — one dir per scheduled agent
  diligence-grid/
  docket-watcher/
  launch-radar/
  reg-monitor/
  renewal-watcher/
scripts/                  # deploy-managed-agent.sh · validate.py · orchestrate.py · lint-tool-scope.py · test-cookbooks.sh
.claude-plugin/
  marketplace.json        # plugin registry
```

Each plugin directory has the same shape:

```
<plugin>/
  .claude-plugin/plugin.json
  .mcp.json               # MCP connector configuration
  CLAUDE.md               # template practice profile — filled in by /<plugin>:cold-start-interview
  README.md
  skills/                 # skills — each is a /<plugin>:<skill> slash command
  agents/                 # scheduled agents (if any)
  hooks/                  # pre- and post-tool hooks (if any)
```
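
Because every user-invocable skill directory maps to a slash command, you can list a plugin's commands straight from the file tree, skipping the pure-reference skills marked `user-invocable: false`. This is a minimal sketch: `list_commands` is a hypothetical helper, not a script in this repo, and it assumes the directory name matches the plugin name and that each skill lives at `skills/<skill>/SKILL.md`.

```bash
# Hypothetical helper: print one /<plugin>:<skill> line per user-invocable skill in a plugin directory.
list_commands() {
  local plugin_dir="${1%/}"
  local plugin skill_file skill
  # Assumption: the directory name is the plugin name.
  plugin="$(basename "$plugin_dir")"
  for skill_file in "$plugin_dir"/skills/*/SKILL.md; do
    # Skip the literal glob pattern when the plugin has no skills.
    [ -f "$skill_file" ] || continue
    # Skip pure-reference skills marked user-invocable: false.
    if grep -q '^user-invocable: false' "$skill_file"; then continue; fi
    skill="$(basename "$(dirname "$skill_file")")"
    printf '/%s:%s\n' "$plugin" "$skill"
  done
}
```

From the repo root, `list_commands commercial-legal` prints that plugin's commands, one per line.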

## Getting Started

### Claude Cowork

In Cowork:

1. Open the **Cowork** tab.
2. Click **Customize** in the left sidebar.
3. Click **Browse plugins** and install the ones you want, **or** upload a custom plugin file (any plugin directory zipped up).

After install, skills fire automatically when relevant, slash commands are available via `/`, and the scheduled agents run on the cadence set in their frontmatter.
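
If you take the upload route, one way to build the zip is sketched here. `package_plugin` is a hypothetical helper; it assumes the `zip` CLI is installed and that an archive with the plugin directory as its top-level folder is an acceptable layout.

```bash
# Hypothetical helper: zip a plugin directory into ./<plugin>.zip for upload.
package_plugin() {
  local plugin_dir="${1%/}"
  local name out
  name="$(basename "$plugin_dir")"
  out="$PWD/$name.zip"
  if [ ! -f "$plugin_dir/.claude-plugin/plugin.json" ]; then
    echo "not a plugin directory: $plugin_dir" >&2
    return 1
  fi
  # Start from a fresh archive; zip would otherwise update an existing one in place.
  rm -f "$out"
  # Assumption: the plugin directory is the top-level folder inside the archive.
  (cd "$(dirname "$plugin_dir")" && zip -qr "$out" "$name")
}
```

Zipping the directory by name keeps hidden entries such as `.claude-plugin/`; running `zip -r out.zip *` from inside the directory would skip them, because `*` does not match dotfiles by default.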

### Claude Code

```bash
# Run these slash commands inside a Claude Code session, not in your shell.
# Add the marketplace (use the absolute path to this repo or a GitHub URL)
/plugin marketplace add <path-to-this-repo>

# Install a plugin — pick the ones that match your practice
/plugin install commercial-legal@claude-for-legal
/plugin install privacy-legal@claude-for-legal
/plugin install corporate-legal@claude-for-legal

# Restart Claude Code, then run setup for each plugin you installed.
# This writes your practice profile to ~/.claude/plugins/config/claude-for-legal/<plugin>/CLAUDE.md
/commercial-legal:cold-start-interview
/privacy-legal:cold-start-interview
/corporate-legal:cold-start-interview
```

**Run the cold-start interview before any other skill.** Every other skill in a plugin reads from the practice profile it writes, and skipping setup is the most common reason a skill produces generic output. The interview takes 10–20 minutes per plugin and asks you to point at seed documents (a signed MSA, a playbook, a prior review memo, or whatever fits the plugin). More seed material is better; a **quick start** option is available if you want to be productive in 2 minutes and refine later.
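
To see which plugins still need setup, you can check the profile path from your shell. A minimal sketch: `missing_profiles` and the `PROFILE_ROOT` override are hypothetical names, and it assumes a missing or empty `CLAUDE.md` means the interview has not been run.

```bash
# Hypothetical helper: print the setup command for each plugin without a profile.
missing_profiles() {
  # PROFILE_ROOT is an illustrative override; the default is the documented path.
  local root="${PROFILE_ROOT:-$HOME/.claude/plugins/config/claude-for-legal}"
  local plugin
  for plugin in "$@"; do
    # Assumption: -s (exists and is non-empty) is a good enough proxy for "set up".
    if [ ! -s "$root/$plugin/CLAUDE.md" ]; then
      echo "/$plugin:cold-start-interview"
    fi
  done
}

missing_profiles commercial-legal privacy-legal corporate-legal
```

No output only means the files exist; it says nothing about how complete each profile is.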

**Connect a research tool.** Without one, citations come from model knowledge alone and are unverified. See [MCP Connectors](#mcp-connectors) below for the full list; CourtListener, Trellis, Descrybe, and Solve Intelligence are the research tools the citation guardrails look for.

To update installed plugins, run `/plugin update`.

### Claude Managed Agents

Five scheduled agents ship as Managed Agents cookbooks: regulatory feed monitor, renewal watcher, docket watcher, diligence grid, and launch radar. Deploy them behind your own orchestrator:

```bash
export ANTHROPIC_API_KEY=sk-ant-...
scripts/deploy-managed-agent.sh reg-monitor
scripts/deploy-managed-agent.sh renewal-watcher
scripts/deploy-managed-agent.sh docket-watcher
scripts/deploy-managed-agent.sh diligence-grid
scripts/deploy-managed-agent.sh launch-radar
```
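
The five calls can also be driven from the cookbook directory itself. A sketch to run from the repo root: `deploy_all` is a hypothetical wrapper, and it assumes each cookbook keeps `agent.yaml` at the top of its directory and that the deploy script exits non-zero on failure.

```bash
# Hypothetical wrapper: deploy every cookbook, stopping at the first failure.
deploy_all() {
  if [ -z "${ANTHROPIC_API_KEY:-}" ]; then
    echo "ANTHROPIC_API_KEY is not set" >&2
    return 1
  fi
  local dir slug
  for dir in managed-agent-cookbooks/*/; do
    # Assumption: a directory with a top-level agent.yaml is a deployable cookbook.
    [ -f "${dir}agent.yaml" ] || continue
    slug="$(basename "$dir")"
    # Assumption: the script returns a non-zero status when a deploy fails.
    if ! scripts/deploy-managed-agent.sh "$slug"; then
      echo "deploy failed: $slug" >&2
      return 1
    fi
  done
}
```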

Each template under [`managed-agent-cookbooks/`](./managed-agent-cookbooks) references the same system prompt and skills as its plugin counterpart. The deploy script resolves file references, uploads skills, creates leaf-worker subagents, and POSTs the orchestrator to `/v1/agents`. See [`scripts/orchestrate.py`](./scripts/orchestrate.py) for a reference event loop that routes `handoff_request` events between agents via your own orchestration layer.
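
The routing idea can be sketched without the API: read events, ignore everything that is not a `handoff_request`, and dispatch only to agents you deployed. This is not the logic of `orchestrate.py`. The `route_handoffs` name, the tab-separated `type / target / payload` line format, and the `matter-42` payload are all assumptions for illustration, not the real event schema.

```bash
# Hypothetical router. Arguments: slugs of the agents you deployed.
# Assumed stdin format (not the API's schema): type<TAB>target<TAB>payload
route_handoffs() {
  local type target payload agent known
  while IFS="$(printf '\t')" read -r type target payload; do
    [ "$type" = "handoff_request" ] || continue
    known=no
    for agent in "$@"; do
      if [ "$agent" = "$target" ]; then known=yes; fi
    done
    if [ "$known" = yes ]; then
      # A real orchestrator would route it as a new steering event to the target session here.
      printf 'dispatch %s %s\n' "$target" "$payload"
    else
      printf 'reject %s\n' "$target" >&2
    fi
  done
}

printf 'handoff_request\tdocket-watcher\tmatter-42\n' | route_handoffs docket-watcher reg-monitor
# prints: dispatch docket-watcher matter-42
```

Checking the target against a fixed list keeps the routing decision in your orchestration layer rather than in the agent that emitted the event.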

> **Research Preview:** subagent delegation (`callable_agents`) is a preview capability and supports a single delegation level. See per-agent READMEs for security tier and handoff guidance.

## How It Fits Together

| | What it is | Where it lives |
|---|---|---|
| **Plugins** | Self-contained practice-area bundles — skills, agents, hooks, and a template practice profile. Install the ones you need. | `<plugin>/` |
| **Skills** | Domain expertise, conventions, and step-by-step methods Claude draws on automatically when relevant — and slash actions you trigger explicitly: `/commercial-legal:review`, `/privacy-legal:dsar-response`, `/litigation-legal:claim-chart`. | `<plugin>/skills/<skill>/SKILL.md` |
| **Agents** | Scheduled or event-driven workflows (renewal watcher, docket watcher, reg-change monitor). They run in the background and post to a channel or write a file. | `<plugin>/agents/` |
| **Practice profile** | Plain-English `CLAUDE.md` describing your playbook, escalation rules, and house style. Every skill reads from it. | `~/.claude/plugins/config/claude-for-legal/<plugin>/CLAUDE.md` |
| **Connectors** | [MCP servers](https://modelcontextprotocol.io/) that wire Claude to your data — CLM, DMS, e-discovery, research platforms, productivity. | `.mcp.json` (per plugin) |
| **Managed-agent cookbooks** | `agent.yaml` + depth-1 subagents + steering examples for headless deployment. | `managed-agent-cookbooks/<slug>/` |

Everything is markdown and JSON. No build step.
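
With no build step, nothing compiles your hand edits, so a quick syntax pass over the JSON files can be useful. A minimal sketch assuming `python3` is on your `PATH`; `bad_json` is a hypothetical helper and is not a stand-in for `scripts/validate.py`.

```bash
# Hypothetical helper: print every .json file under a directory that fails to parse.
bad_json() {
  # The pattern also matches dotfiles such as .mcp.json.
  find "$1" -type f -name '*.json' ! -path '*/.git/*' | while IFS= read -r file; do
    # Assumption: python3 is available. json.tool exits non-zero on invalid JSON.
    if ! python3 -m json.tool "$file" >/dev/null 2>&1; then
      echo "$file"
    fi
  done
}
```

`bad_json .` prints nothing when every file parses. It checks syntax only, not whether the fields are the ones a plugin expects.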

## Vertical Plugins

Grouped by where the work sits. Each plugin's cold-start interview is what tailors it to your team — start there.

### Transactional & advisory

| Plugin | What it adds |
|---|---|
| **[commercial-legal](./commercial-legal)** | Playbook-aware review of vendor agreements, NDAs, and SaaS subscriptions. Amendment tracing. Renewal register with cancel-by alerts. Escalation routing. Stakeholder summaries. |
| **[corporate-legal](./corporate-legal)** | M&A diligence with tabular review and citation-per-cell. Disclosure schedules, closing checklists, written consents, board minutes. Entity compliance tracker. Post-close integration. |
| **[privacy-legal](./privacy-legal)** | Privacy triage (PIA vs DPIA vs proceed), PIA generation, DPA review as controller or processor, DSAR response. Policy monitor watches drift between policy and practice. |
| **[product-legal](./product-legal)** | Launch review against house risk calibration. Marketing claims check. "Is this a problem?" triage for Slack questions. Feature risk assessment. |
| **[employment-legal](./employment-legal)** | Hire and termination review with jurisdiction-specific flags. Worker classification. Leave tracker (FMLA/CFRA/PFL/ADA). Internal investigations. Policy drafting with state supplements. |
| **[ai-governance-legal](./ai-governance-legal)** | AI use-case triage against your registry. Impact assessments across regimes in scope. Vendor AI review. Reg-to-policy gap analysis. |
| **[regulatory-legal](./regulatory-legal)** | Regulatory feed watcher, policy diff, gap tracker, NPRM comment-period tracker. The Monday-morning digest your team actually reads. |
| **[ip-legal](./ip-legal)** | Trademark clearance, FTO triage, C&D drafting and triage, DMCA takedown and counter-notice, OSS compliance, IP clause review, portfolio tracking. |

### Litigation

| Plugin | What it adds |
|---|---|
| **[litigation-legal](./litigation-legal)** | Covers two sides of the practice. **In-house/portfolio:** matter intake, portfolio status, legal holds, outside counsel status, demands. **Firm/solo:** chronology building, claim charts (patent and civil), deposition prep, privilege log review, brief drafting. |

### Learning & practice

| Plugin | What it adds |
|---|---|
| **[law-student](./law-student)** | Socratic drilling, case briefing, outline building, IRAC grading, cold-call prep, flashcards, bar prep, exam forecasting, study planning. **Learning mode, not answer mode** — it never writes the answer for you. |
| **[legal-clinic](./legal-clinic)** | Professor setup and student semester ramp. Per-practice-area supervisor guide with pedagogy posture (assist / guide / teach). Structured intake with cross-area issue spotting. Deadline tracking with malpractice-aware caution. Memo scaffolds, client letters (routine and plain-language), semester handoffs. Built within the bounds of ABA Formal Op. 512. |

### Ecosystem

| Plugin | What it adds |
|---|---|
| **[legal-builder-hub](./legal-builder-hub)** | Community skill discovery and install with a real trust layer — watched registries, a QA framework (`/legal-builder-hub:skills-qa`), SHA-pinned updates, and a mandatory trust check before anything lands in your environment. |

### External / partner-built

Plugins under [`external_plugins/`](./external_plugins) are built and maintained by their vendors. They install from this marketplace like any other plugin, but the vendor owns the code, the connector, and the support channel.

| Plugin | Built by | What it adds |
|---|---|---|
| **[cocounsel-legal](./external_plugins/cocounsel-legal)** | Thomson Reuters | Westlaw Deep Research with fully cited reports covering case law, statutes, regulations, Practical Law, and secondary sources across up to three U.S. jurisdictions per run. Requires a CoCounsel Legal subscription with the MCP connector enabled. Support: cocounselsupport@tr.com. |

## The Trust Layer for Community Legal Skills

The community is building legal skills fast — registries like LegalOps Consulting's `lpm-skills` and Lawvable already list dozens. But nobody certifies community skills, and a lawyer installing a random skill from GitHub is installing code that runs with access to their matter files, their practice profile, and their research connectors.

`legal-builder-hub` gives the ecosystem the trust layer it's missing:

- **Security review** — hidden-content scan, injection detection, structural trust check on every install
- **Allowlist** — restrictive-by-default source gate (registries, publishers, connectors, licenses)
- **License gate** — deployment-context-aware license policy (personal / firm-internal / product-embedding)
- **Freshness gate** — tracks whether bundled reference content (regulations, statutes, procedures) has passed its verification window, and warns at invocation
- **Re-scan at update** — a skill that was clean at v1.0 and poisoned at v1.1 gets caught
- **Install log** — an auditable record of what's installed, from where, under what license, with what review verdict
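
The freshness gate boils down to a date comparison. The sketch below shows the idea only and is not how `legal-builder-hub` stores or checks this data: `freshness_check`, the `reference,verify-by` line format, and the sample file names and dates are all hypothetical.

```bash
# Hypothetical check. Assumed stdin format: <reference>,<verify-by date as YYYY-MM-DD>
# Optional argument: today's date, defaulting to the system date.
freshness_check() {
  local today="${1:-$(date +%F)}"
  local ref verify_by
  while IFS=, read -r ref verify_by; do
    # ISO 8601 dates sort chronologically as strings, so a string compare is enough.
    if [ "$today" \> "$verify_by" ]; then
      printf 'STALE %s (verify by %s)\n' "$ref" "$verify_by"
    fi
  done
}

printf 'statute-a.md,2025-01-31\nrule-b.md,2025-12-31\n' | freshness_check 2025-06-01
# prints: STALE statute-a.md (verify by 2025-01-31)
```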

The allowlist is restrictive by default. Permissive mode is an explicit choice. A non-lawyer gets routed to their attorney contact, not an "install anyway" button.
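
One way to read that policy as a decision order is sketched here. It is an interpretation, not the plugin's code: `install_decision`, its argument shorthand and its output strings are this sketch's own names.

```bash
# Hypothetical gate. Arguments: source on allowlist.yaml (yes/no), role, skills-qa verdict, optional mode.
install_decision() {
  local listed="$1" role="$2" verdict="$3" mode="${4:-restrictive}"
  if [ "$listed" != "yes" ] && [ "$mode" != "permissive" ]; then
    echo "block"                 # the restrictive default refuses off-list sources
  elif [ "$role" != "lawyer" ] && [ "$verdict" != "READY" ]; then
    echo "route-to-attorney"     # non-lawyers get no install prompt after MATERIAL CONCERNS or REFUSE
  elif [ "$verdict" = "REFUSE" ]; then
    echo "block"                 # the hub rejects anything that fails skills-qa
  elif [ "$listed" != "yes" ]; then
    echo "continue-with-warning" # only when permissive mode was chosen explicitly
  else
    echo "continue"              # on to the install step
  fi
}
```

The role check comes before the permissive branch so permissive mode cannot become an override for a non-lawyer when the verdict is MATERIAL CONCERNS or REFUSE.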

Community skills go through the same design review (`/legal-builder-hub:skills-qa`) as the first-party plugins. If you build for lawyers, run the QA against your own skill before publishing. It's the review a lawyer would do if they could read code.

## MCP Connectors

> [!IMPORTANT]
> **Connect a research tool first.** Every plugin ships with legal research connectors already configured — CourtListener, Trellis, Descrybe, Solve Intelligence, and others depending on practice area. You authorize them once, and from then on Claude pulls from authoritative sources and verifies its citations against current databases instead of relying on training knowledge. Citations that come through a research connector are tagged with the source. Citations from model knowledge alone are flagged `[verify]` and, if no research tool is connected at all, the reviewer note above the deliverable records that sources weren't verified so you know to check. The connectors are what make the cites trustworthy — set them up before you set up anything else.
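
Since unverified citations carry a visible tag, a reviewer can list them before sign-off. A minimal sketch: `verify_gate` is a hypothetical helper, and it assumes the draft is saved as plain text or markdown with the literal string `[verify]` intact.

```bash
# Hypothetical helper: print lines still tagged [verify] and fail if any remain.
# Exit status: 0 = no tags, 1 = tags remain, 2 = file not readable.
verify_gate() {
  if [ ! -r "$1" ]; then
    echo "cannot read: $1" >&2
    return 2
  fi
  # -F matches the brackets literally; -n prefixes each hit with its line number.
  if grep -nF '[verify]' "$1"; then
    return 1
  fi
  return 0
}
```

A clean exit only means no tags remain in the file. It does not confirm that any citation is correct; that check stays with the reviewing attorney.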

These plugins ship connectors for the systems legal teams live in. A connector lets Claude read from and (where scoped) write to your data; skills and commands call the connectors to do their work.

| Connector | What it gives Claude | Plugins | Notes |
|---|---|---|---|
| **Slack** | Read channels, search, send messages and canvases | all plugins | Your workspace |
| **Google Drive** | Read docs, sheets, slides; fetch by link | all plugins | Your account |
| **CoCounsel Legal (Thomson Reuters)** | Westlaw Deep Research: cited reports across case law, statutes, regulations, Practical Law | `cocounsel-legal` | Customer subscription; OAuth |
| **Box** | Read files and folders in VDRs and matter rooms | `corporate-legal` | Your tenant |
| **Ironclad** | Read the contract register, renewal dates, clauses | `commercial-legal` | Customer subscription |
| **DocuSign / DocuSign CLM** | Envelope status, executed contracts, CLM metadata | `commercial-legal` | Customer subscription |
| **iManage** | Read from the DMS — matter workspaces, document versions | `commercial-legal`, `corporate-legal` | Customer subscription |
| **Everlaw** | E-discovery productions, tagged sets, chronologies | `litigation-legal` | Customer subscription |
| **CourtListener** | Federal dockets and opinions | `legal-clinic`, `ip-legal`, `litigation-legal`, `law-student` | Public; optional API key |
| **Trellis** | State court dockets and motions | `litigation-legal` | Customer subscription |
| **Aurora** | Clinic-style matter management and calendaring | `litigation-legal` | Customer subscription |
| **Definely** | In-document drafting and defined-terms checks | `commercial-legal`, `corporate-legal` | Customer subscription |
| **Lawve AI** | Contract review assist and clause libraries | `legal-builder-hub` | Customer subscription |
| **Courtroom5** | Self-represented litigant workflow | `legal-clinic` | Customer subscription |
| **Descrybe** | Case law research and summarization | `legal-clinic`, `ip-legal`, `law-student` | Customer subscription |
| **Solve Intelligence** | Patent drafting and prosecution | `corporate-legal`, `ip-legal` | Customer subscription |
| **TopCounsel** | Matter routing and outside counsel panel | `commercial-legal`, `corporate-legal`, `litigation-legal` | Customer subscription |
| **Linear** | Launch tracker, issue tracking | `product-legal` | Customer workspace |
| **Atlassian (Jira)** | Launch tracker, issue tracking | `product-legal` | Customer workspace |
| **Asana** | Launch tracker, project tracking | `product-legal` | Customer workspace |

> Connectors marked "customer subscription" need the customer's own account and API key. Configure them in each plugin's `.mcp.json` or via `claude mcp` in your Claude Code setup.
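
As a rough sketch of the `.mcp.json` route, the script below writes one connector entry to a scratch directory so you can see the shape before editing a plugin's real file. The server name `example-clm`, the URL, the `EXAMPLE_CLM_API_KEY` variable, and bearer-token auth over HTTP are all placeholders; your vendor's docs determine the real endpoint and auth scheme.

```shell
#!/bin/sh
set -eu

# Scratch directory, so no existing .mcp.json gets overwritten.
work_dir="$(mktemp -d)"

# The quoted heredoc delimiter stops this shell from expanding ${...},
# so the file holds a variable reference instead of the key itself.
# Hypothetical: server name, URL, variable name, and bearer-token auth.
cat > "$work_dir/.mcp.json" <<'JSON'
{
  "mcpServers": {
    "example-clm": {
      "type": "http",
      "url": "https://mcp.example.com/mcp",
      "headers": {
        "Authorization": "Bearer ${EXAMPLE_CLM_API_KEY}"
      }
    }
  }
}
JSON

cat "$work_dir/.mcp.json"
```

Referencing the key through an environment variable keeps it out of version control. If a plugin already has a `.mcp.json`, merge the entry into its `mcpServers` object rather than replacing the file.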

> **Building a connector?** See [CONNECTORS.md](./CONNECTORS.md) for what a good legal MCP server looks like and how to submit yours for inclusion.

## Claude for Microsoft 365

Lawyers live in Word and Excel. **Every contract-touching skill in this repo is authored to work in the Claude for Word sidebar, with tracked changes as the output mode.** That covers `commercial-legal:review` (vendor agreements, NDAs, SaaS subscriptions), `commercial-legal:amendment-history`, `ip-legal:ip-clause-review`, `ai-governance-legal:vendor-ai-review`, `privacy-legal:dpa-review`, and the diligence extraction in `corporate-legal`. A reviewer accepts or rejects each change exactly as they would in a human markup; numbering, defined terms, cross-references, and styles are preserved.

The Excel-facing skills produce workbooks that open cleanly: `corporate-legal:tabular-review` writes a multi-sheet `.xlsx` with a sources sheet, `litigation-legal:claim-chart` writes an element-by-element claim chart with citation columns, `corporate-legal:entity-compliance` writes the compliance register with deadline columns, and `commercial-legal:renewal-tracker` exports the renewal register sorted by cancel-by date.

Install Claude for Microsoft 365 from **[Microsoft AppSource](https://marketplace.microsoft.com/en-us/product/office/wa200010453)**. Once installed, the skills from any plugin you've enabled are available from the sidebar via `/`, and connectors are reachable from the same surface. A single thread can span Word, Excel, PowerPoint, and Outlook.

For IT admins deploying the add-in against your own cloud (Vertex AI, Bedrock, or an internal gateway) rather than Anthropic's API, see the separate [`claude-for-msft-365-install`](https://github.com/anthropics/financial-services/tree/main/claude-for-msft-365-install) tooling.

## Making It Yours

These are reference templates. They get better when you tune them to how your team works — and the customization mechanism is the plugin itself, not a config file buried in a repo.

- **Run the cold-start interview.** This is the main way to customize a plugin. It asks how your practice works, reads your seed documents, and writes your practice profile. Every other skill reads from that profile. Running `/commercial-legal:cold-start-interview` with five signed MSAs, your playbook, and your escalation matrix will make the review skills noticeably sharper.
- **Edit the practice profile.** Your profile lives at `~/.claude/plugins/config/claude-for-legal/<plugin>/CLAUDE.md`. Edit it directly for small fixes — a wrong escalation threshold, a new integration, a policy update. It survives plugin updates.
- **Re-run setup.** Run `/<plugin>:cold-start-interview` again for a full re-interview when your practice shifts materially (new jurisdiction, new CLM, new policy).
- **Swap connectors.** Point `.mcp.json` at your CLM, DMS, e-discovery platform, launch tracker, or HRIS. When a connector isn't configured, skills fall back gracefully instead of silently doing nothing.
- **Bring your playbook and templates.** Drop your terminology, house style, and branded templates into the plugin's `CLAUDE.md` and `references/`. The skills will pick them up.
- **Fork skills for house style.** Every skill is a markdown file under `skills/`. Edit the steps, the gates, the output format.
- **Add scheduled agents.** The agents under `<plugin>/agents/` are markdown with a cron-style schedule. Add your own for the watchers your team needs.
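
Because every skill reads from the practice profile, one cautious way to hand-edit it is to back it up, change one value, and review the diff. This minimal sketch runs against a scratch file; the `backup_profile` helper, the profile text, and the thresholds are made up for illustration, and a real profile's layout will differ.

```shell
#!/bin/sh
set -eu

# Hypothetical helper: copy a file to a timestamped backup and print the backup path.
backup_profile() {
  copy="$1.$(date +%Y%m%d%H%M%S).bak"
  cp "$1" "$copy"
  printf '%s\n' "$copy"
}

# Scratch stand-in for ~/.claude/plugins/config/claude-for-legal/<plugin>/CLAUDE.md,
# filled with made-up content.
profile="$(mktemp -d)/CLAUDE.md"
printf '%s\n' '# Practice profile' 'Escalate to GC above: USD 100,000' > "$profile"

backup="$(backup_profile "$profile")"

# Read from the backup and write to the profile, which avoids non-portable `sed -i`.
sed 's/USD 100,000/USD 250,000/' "$backup" > "$profile"

# diff exits non-zero when the files differ, so keep that from stopping the script.
diff -u "$backup" "$profile" || true
```

Taking the same backup before a full re-interview lets you compare the new profile against the old one.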

No build step. Everything is markdown and JSON.
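
With nothing to compile, forking a skill for house style can be as small as a copy and a rename. The sketch below assumes each skill sits at `<plugin>/skills/<skill-name>/SKILL.md` with a `name:` line in its frontmatter; the `fork_skill` helper, the `nda-review-house` name, and the fixture contents are hypothetical.

```shell
#!/bin/sh
set -eu

# Hypothetical helper: fork_skill <plugin-dir> <existing-skill> <new-skill>
fork_skill() {
  src="$1/skills/$2"
  dst="$1/skills/$3"
  # Refuse to touch an existing skill directory.
  if [ -e "$dst" ]; then
    echo "already exists: $dst" >&2
    return 1
  fi
  cp -R "$src" "$dst"
  # Rewrite only the first name: line, leaving later ones in the body alone.
  sed "1,/^name: /s/^name: .*/name: $3/" "$src/SKILL.md" > "$dst/SKILL.md"
}

# Scratch fixture standing in for a plugin checkout (made-up contents).
plugin_dir="$(mktemp -d)/commercial-legal"
mkdir -p "$plugin_dir/skills/nda-review"
printf '%s\n' '---' 'name: nda-review' 'description: Review an NDA.' '---' \
  > "$plugin_dir/skills/nda-review/SKILL.md"

fork_skill "$plugin_dir" nda-review nda-review-house
cat "$plugin_dir/skills/nda-review-house/SKILL.md"
```

Give the fork its own description as well, so it is distinguishable from the original when a skill is chosen.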

## Skill & Command Reference

The full map across all plugins. The cold-start interview is the first thing to run in any plugin.

### ai-governance-legal

| Command | Skill | What it does |
|---|---|---|
| `/ai-governance-legal:cold-start-interview` | cold-start-interview | Cold-start — learns your AI governance practice |
| `/ai-governance-legal:ai-inventory` | ai-inventory | EU AI Act per-system inventory — track each system's role and risk tier |
| `/ai-governance-legal:use-case-triage` | use-case-triage | Classify an AI use case as approved, conditional, or not approved |
| `/ai-governance-legal:aia-generation` | aia-generation | Run an AI impact assessment in house format |
| `/ai-governance-legal:vendor-ai-review` | vendor-ai-review | Review vendor AI terms against governance positions |
| `/ai-governance-legal:reg-gap-analysis` | reg-gap-analysis | Diff a new AI regulation against your governance posture |
| `/ai-governance-legal:policy-monitor` | policy-monitor | Keep the AI policy current with practice |
| `/ai-governance-legal:policy-starter` | policy-starter | Draft a firm AI usage policy from published model policies, adapted to your practice profile |
| `/ai-governance-legal:matter-workspace` | matter-workspace | Manage matter workspaces (practice-level) |

### legal-builder-hub

| Command | Skill | What it does |
|---|---|---|
| `/legal-builder-hub:cold-start-interview` | cold-start-interview | Practice profile interview and starter-pack recommendation |
| `/legal-builder-hub:registry-browser` | registry-browser | Search watched registries for community legal skills |
| `/legal-builder-hub:skill-installer` | skill-installer | Install a community skill with trust checks |
| `/legal-builder-hub:skills-qa` | skills-qa | Evaluate a skill against the Design Framework |
| `/legal-builder-hub:related-skills-surfacer` | related-skills-surfacer | Suggest community skills from activity in other plugins |
| `/legal-builder-hub:auto-updater` | auto-updater | Check for updates to installed community skills |
| `/legal-builder-hub:disable` | skill-manager | Disable a community skill without removing files |
| `/legal-builder-hub:uninstall` | skill-manager | Uninstall a community skill installed via the hub |
| scheduled | registry-sync (agent) | Periodic check of watched registries for updates |

### legal-clinic

| Command | Skill | What it does |
|---|---|---|
| `/legal-clinic:cold-start-interview` | cold-start-interview | Professor setup — areas, jurisdiction, supervision style |
| `/legal-clinic:build-guide` | build-guide | Professor practice-area guide — intake, pedagogy posture, review gates |
| `/legal-clinic:ramp` | ramp | Student semester onboarding with practice exercises |
| `/legal-clinic:client-intake` | client-intake | Structured intake with cross-area issue spotting |
| `/legal-clinic:client-comms-log` | client-comms-log | Log a client communication — append-only per-case record |
| `/legal-clinic:research-start` | research-start | Research roadmap — statutes, case law, search terms |
| `/legal-clinic:memo` | memo | IRAC-scaffolded analysis memo with research gaps flagged |
| `/legal-clinic:draft` | draft | First draft of a common clinic document |
| `/legal-clinic:client-letter` | client-letter · plain-language-letters | Routine client correspondence from templates |
| `/legal-clinic:status` | status | Case status by audience — client, professor, court-ready |
| `/legal-clinic:deadlines` | deadlines | Track case deadlines with malpractice-aware warnings |
| `/legal-clinic:supervisor-review-queue` | supervisor-review-queue | Professor's review queue (if formal supervision) |
| `/legal-clinic:semester-handoff` | semester-handoff | End-of-semester case handoff memos |

### commercial-legal

| Command | Skill | What it does |
|---|---|---|
| `/commercial-legal:cold-start-interview` | cold-start-interview | Cold-start interview that learns your commercial contracts practice |
| `/commercial-legal:review` | vendor-agreement-review · nda-review · saas-msa-review | Review vendor agreement, NDA, or SaaS subscription |
| `/commercial-legal:amendment-history` | amendment-history | Trace contract changes across base and amendments |
| `/commercial-legal:renewal-tracker` | renewal-tracker | Show contracts with cancel-by deadlines within 90 days |
| `/commercial-legal:escalation-flagger` | escalation-flagger | Route a contract issue and draft the ask |
| `/commercial-legal:review-proposals` | (internal) | Review and approve pending playbook update proposals |
| `/commercial-legal:matter-workspace` | matter-workspace | Manage matter workspaces (practice-level) |
| — | stakeholder-summary | Translates a review into a business-stakeholder summary |
| scheduled | renewal-watcher (agent) | Weekly sweep of the renewal register |
| scheduled | deal-debrief (agent) | Weekly roundup of signed agreements with deviations |
| scheduled | playbook-monitor (agent) | Proposes playbook updates when a clause has drifted |

### corporate-legal

| Command | Skill | What it does |
|---|---|---|
| `/corporate-legal:cold-start-interview` | cold-start-interview | House cold-start, with optional `--new-deal` kickoff |
| `/corporate-legal:tabular-review` | tabular-review | Tabular review — one row per document, every cell cited |
| `/corporate-legal:diligence-issue-extraction` | diligence-issue-extraction | Extract issues from VDR documents per house thresholds |
| `/corporate-legal:material-contract-schedule` | material-contract-schedule | Build material contracts disclosure schedule |
| `/corporate-legal:closing-checklist` | closing-checklist | Show what's blocking close, with the critical path |
| `/corporate-legal:written-consent` | written-consent | Draft board or committee consent in house format |
| `/corporate-legal:entity-compliance` | entity-compliance | Entity compliance tracker across jurisdictions |
| `/corporate-legal:integration-management` | integration-management | Post-closing integration tracker, including consents |
| `/corporate-legal:matter-workspace` | matter-workspace | Manage matter workspaces (practice-level) |
| — | board-minutes | Drafts board or committee minutes in house format |
| — | deal-team-summary | Aggregates diligence findings into a deal briefing |
| — | ai-tool-handoff | Detects Luminance/Kira, QAs bulk-tool output |
| scheduled | dataroom-watcher (agent) | Monitors VDR uploads and posts checklist status |

### employment-legal

| Command | Skill | What it does |
|---|---|---|
| `/employment-legal:cold-start-interview` | cold-start-interview | Cold-start — learns jurisdictions and escalation rules |
| `/employment-legal:wage-hour-qa` | wage-hour-qa | Jurisdiction-aware wage/hour and employment Q&A |
| `/employment-legal:hiring-review` | hiring-review | Review offer letter and restrictive covenants |
| `/employment-legal:termination-review` | termination-review | Termination review with high-risk flag detection |
| `/employment-legal:worker-classification` | worker-classification | Classify a proposed engagement against the state test |
| `/employment-legal:policy-drafting` | policy-drafting | Draft employment policy with state supplements |
| `/employment-legal:leave-tracker` | leave-tracker | Check open leaves for deadline alerts |
| `/employment-legal:log-leave` | log-leave | Add a new leave to the leave register |
| `/employment-legal:investigation-open` | internal-investigation | Open a new internal investigation matter |
| `/employment-legal:investigation-add` | internal-investigation | Add data to an open investigation — docs, notes |
| `/employment-legal:investigation-memo` | internal-investigation | Draft or update the privileged investigation memo |
| `/employment-legal:investigation-query` | internal-investigation | Ask questions against an open investigation log |
| `/employment-legal:investigation-summary` | internal-investigation | Draft audience-specific summary from investigation memo |
| `/employment-legal:expansion-kickoff` | international-expansion | Kick off expansion planning for a new country |
| `/employment-legal:expansion-update` | international-expansion | Update status of an in-progress expansion project |
| `/employment-legal:matter-workspace` | matter-workspace | Manage matter workspaces (practice-level) |
| — | handbook-updates | Diffs handbook changes and flags state supplement impacts |
| scheduled | leave-tracker (agent) | Weekly monitor of open leaves with hard deadlines |

### ip-legal

| Command | Skill | What it does |
|---|---|---|
| `/ip-legal:cold-start-interview` | cold-start-interview | Cold-start interview that learns your IP practice and posture |
| `/ip-legal:clearance` | clearance | Trademark clearance first pass — knockout + similar marks |
| `/ip-legal:fto-triage` | fto-triage | Freedom-to-operate triage, not an FTO opinion |
| `/ip-legal:invention-intake` | invention-intake | Invention disclosure first-pass screen — novelty, obviousness, §101, bar dates |
| `/ip-legal:cease-desist` | cease-desist | Draft a C&D or triage one you received |
| `/ip-legal:takedown` | takedown | DMCA notice, response triage, or §512(g) counter-notice |
| `/ip-legal:infringement-triage` | infringement-triage | Infringement triage across all four IP rights |
| `/ip-legal:ip-clause-review` | ip-clause-review | Review IP clauses — assignment, license, warranties |
| `/ip-legal:oss-review` | oss-review | Open source license compliance check |
| `/ip-legal:portfolio` | portfolio | Track IP portfolio deadlines and renewals |
| `/ip-legal:matter-workspace` | matter-workspace | Manage matter workspaces (practice-level) |
| scheduled | ip-renewal-watcher (agent) | Weekly report of IP portfolio deadlines |

### litigation-legal

| Command | Skill | What it does |
|---|---|---|
| `/litigation-legal:cold-start-interview` | cold-start-interview | Cold-start — risk, landscape, house brief style |
| `/litigation-legal:matter-intake` | matter-intake | Intake a new matter — writes matter.md and history |
| `/litigation-legal:matter-briefing` | matter-briefing | Deep briefing on one matter for a call |
| `/litigation-legal:matter-update` | matter-update | Append a dated event to a matter's history |
| `/litigation-legal:portfolio-status` | portfolio-status | Portfolio rollup — risk, deadlines, stale matters |
| `/litigation-legal:matter-close` | matter-close | Close a matter — archive, retain record |
| `/litigation-legal:matter-workspace` | matter-workspace | Manage matter workspaces (practice-level) |
| `/litigation-legal:demand-intake` | demand-intake | Pre-drafting context — parties, facts, leverage |
| `/litigation-legal:demand-draft` | demand-draft | Draft demand letter with FRE 408 gate and .docx output |
| `/litigation-legal:demand-received` | demand-received | Triage inbound demand — options, portfolio cross-check |
| `/litigation-legal:subpoena-triage` | subpoena-triage | Triage subpoena — scope, burden, privilege, plan |
| `/litigation-legal:legal-hold` | legal-hold | Issue, refresh, release, or report on legal holds |
| `/litigation-legal:oc-status` | oc-status | Weekly status-request emails to outside counsel |
| `/litigation-legal:claim-chart` | claim-chart | Element chart — patent or civil cause of action |
| `/litigation-legal:chronology` | chronology | Build or update a chronology from sources and uploads |
| `/litigation-legal:deposition-prep` | deposition-prep | Deposition outline tied to case theory |
| `/litigation-legal:privilege-log-review` | privilege-log-review | First-pass privilege log review with flags |
| `/litigation-legal:brief-section-drafter` | brief-section-drafter | Draft a brief section in house style |
| scheduled | docket-watcher (agent) | Monitors court dockets for filings and deadlines |

### privacy-legal

| Command | Skill | What it does |
|---|---|---|
| `/privacy-legal:cold-start-interview` | cold-start-interview | Cold-start — learns your privacy practice |
| `/privacy-legal:use-case-triage` | use-case-triage | Decide whether a use case needs a PIA, needs a GDPR DPIA, or can proceed |
| `/privacy-legal:pia-generation` | pia-generation | Generate a Privacy Impact Assessment in house format |
| `/privacy-legal:dpa-review` | dpa-review | Review a DPA — auto-detects controller vs processor |
| `/privacy-legal:dsar-response` | dsar-response | Walk through a DSAR (verify, locate, assess) and draft the response |
| `/privacy-legal:reg-gap-analysis` | reg-gap-analysis | Diff a regulation against current policy and practice |
| `/privacy-legal:policy-monitor` | policy-monitor | Keep the privacy policy current with practice |
| `/privacy-legal:matter-workspace` | matter-workspace | Manage matter workspaces (practice-level) |

### product-legal

| Command | Skill | What it does |
|---|---|---|
| `/product-legal:cold-start-interview` | cold-start-interview | Cold-start — connects launch tracker, learns calibration |
| `/product-legal:is-this-a-problem` | is-this-a-problem | Fast "is this a problem?" answer for quick questions |
| `/product-legal:launch-review` | launch-review | Full launch review against framework and calibration |
| `/product-legal:marketing-claims-review` | marketing-claims-review | Review marketing copy for claims that need work |
| `/product-legal:matter-workspace` | matter-workspace | Manage matter workspaces (practice-level) |
| — | feature-risk-assessment | Deep-dive risk assessment of a single feature flagged by launch review |
| scheduled | launch-watcher (agent) | Monitors launch tracker for upcoming reviews |

### regulatory-legal

| Command | Skill | What it does |
|---|---|---|
| `/regulatory-legal:cold-start-interview` | cold-start-interview | Cold-start — watchlist, policy index, materiality |
| `/regulatory-legal:reg-feed-watcher` | reg-feed-watcher | Check regulatory feeds now and report what's new |
| `/regulatory-legal:policy-diff` | policy-diff | Diff a regulatory change against the policy library |
| `/regulatory-legal:gaps` | gap-surfacer | Track open gaps that are flagged and not yet closed |
| `/regulatory-legal:policy-redraft` | policy-redraft | Marked-up policy redraft closing a gap — proposal for the policy owner's review |
| `/regulatory-legal:comments` | (tracker) | Review open NPRM comment periods and deadlines |
| `/regulatory-legal:matter-workspace` | matter-workspace | Manage matter workspaces (practice-level) |
| scheduled | reg-change-monitor (agent) | Scheduled regulatory feed sweep with materiality filter |

### law-student

| Command | Skill | What it does |
|---|---|---|
| `/law-student:cold-start-interview` | cold-start-interview | About-you interview — classes, bar, learning style |
| `/law-student:socratic-drill` | socratic-drill | Socratic drill — it asks, you answer, it pushes back |
| `/law-student:case-brief` | case-brief | Brief a case in your preferred format |
| `/law-student:outline-builder` | outline-builder | Build or extend an outline in your format |
| `/law-student:irac-practice` | irac-practice | Grade IRAC essay — structure, issues, rules, analysis |
| `/law-student:legal-writing` | legal-writing | Structural feedback on your writing — never rewrites |
| `/law-student:cold-call-prep` | cold-call-prep | Predict professor's questions and drill them |
| `/law-student:bar-prep-questions` | bar-prep-questions | MBE or essay questions targeted at weak subjects |
| `/law-student:flashcards` | flashcards | Generate or drill flashcards — Leitner-style |
| `/law-student:exam-forecast` | exam-forecast | Analyze past exams to forecast likely emphases |
| `/law-student:study-plan` | study-plan | Build or update a long-term study plan |
| `/law-student:session` | study-plan | Run a focused N-question session; update the plan |

### cocounsel-legal (Thomson Reuters)

| Command | Skill | What it does |
|---|---|---|
| `/cocounsel-legal:deep-research` | deep-research | Run Westlaw Deep Research — start, poll, and present a fully cited report |

## Contributing

Everything here is markdown and JSON. Fork, edit, PR.

- **New skill** → add it under `<plugin>/skills/<skill-name>/SKILL.md` with the frontmatter the existing skills use (`name`, `description`, `argument-hint`). Keep the description under 1024 characters; it's the trigger signal. The skill is invocable as `/<plugin>:<skill-name>`. Mark pure-reference skills `user-invocable: false`.
- **New agent** → add `<plugin>/agents/<name>.md` with scheduling frontmatter and the system prompt. Add a matching `managed-agent-cookbooks/<name>/` if you want headless deployment.
- **Community skills** → use `/legal-builder-hub:skill-installer` to test a community skill in your environment. Before installing, the hub runs `/legal-builder-hub:skills-qa`, which scores the skill against the Legal Skill Design Framework (nine design parameters, three legal failure modes, a trust-surface check), and rejects anything that fails.
- **Validate cookbooks before pushing** → `bash scripts/test-cookbooks.sh` dry-runs every managed-agent cookbook and lints orchestrator tool scope.
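
The new-skill step can be sketched as a scaffold plus a check on the 1024-character limit. The `sow-review` skill, its text, and the `check_description` helper are hypothetical, and the check assumes the description fits on a single frontmatter line; copy an existing skill's frontmatter for the exact conventions.

```shell
#!/bin/sh
set -eu

# Scratch stand-in for a plugin directory; use the real one in your fork.
plugin_dir="$(mktemp -d)/commercial-legal"
skill="sow-review"   # hypothetical skill name
skill_file="$plugin_dir/skills/$skill/SKILL.md"
mkdir -p "$plugin_dir/skills/$skill"

# Made-up frontmatter values and body.
cat > "$skill_file" <<'EOF'
---
name: sow-review
description: Review a statement of work against the playbook. Use when the user shares an SOW.
argument-hint: "[file]"
---

# SOW review

1. Read the practice profile.
2. Flag deviations from the playbook for attorney review.
EOF

# Hypothetical helper: succeed only if the first description: line is
# non-empty and under 1024 characters (single-line descriptions only).
check_description() {
  desc="$(sed -n 's/^description: //p' "$1" | head -n 1)"
  [ -n "$desc" ] && [ "${#desc}" -lt 1024 ]
}

if check_description "$skill_file"; then
  echo "ok: /commercial-legal:$skill"
else
  echo "description missing or too long" >&2
  exit 1
fi
```

Some shells count bytes rather than characters in `${#desc}`, so the check may be slightly strict for non-ASCII text such as `§`.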

## License

Licensed under the [Apache License, Version 2.0](LICENSE).

Copyright 2026 Anthropic PBC.
